---
title: Prompt engineering overview
url: https://platform.claude.com/docs/en/build-with-claude/prompt-engineering/overview
description: Learn when prompt engineering is the right solution, and find Claude prompting techniques and interactive tutorials.
---

## Before prompt engineering

This guide assumes that you have:

1. A clear definition of the success criteria for your use case
2. A way to test empirically against those criteria
3. A first draft prompt you want to improve

If any of these are missing, establish them first. See [Define success criteria and build evaluations](https://platform.claude.com/docs/en/test-and-evaluate/develop-tests) for tips and guidance.
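
The three prerequisites above can fit in a very small script. The following is a minimal sketch, assuming a sentiment classification task graded by exact match. The task, the accuracy target, the test cases, and every name in the code (including `fake_model`, which stands in for a real model call) are hypothetical.

```python
from dataclasses import dataclass
from typing import Callable


@dataclass(frozen=True)
class EvalCase:
    text: str      # input inserted into the prompt
    expected: str  # lowercase label that counts as correct


# 1. Success criterion (hypothetical target)
TARGET_ACCURACY = 0.9

# 2. Empirical test: a few labeled cases (hypothetical data)
CASES = [
    EvalCase("I love this blender.", "positive"),
    EvalCase("It broke after two days.", "negative"),
    EvalCase("Works great, no complaints.", "positive"),
]

# 3. First draft prompt (hypothetical)
DRAFT_PROMPT = (
    "Classify the sentiment of this review as positive or negative. "
    "Reply with one word.\n\n{text}"
)


def accuracy(
    prompt: str, cases: list[EvalCase], call_model: Callable[[str], str]
) -> float:
    """Return the fraction of cases whose normalized reply matches the label."""
    passed = sum(
        call_model(prompt.format(text=case.text)).strip().lower() == case.expected
        for case in cases
    )
    return passed / len(cases)


def fake_model(prompt: str) -> str:
    """Hypothetical stand-in for a model call: a crude keyword check."""
    return "Positive" if "love" in prompt.lower() else "Negative"


score = accuracy(DRAFT_PROMPT, CASES, fake_model)
print(f"accuracy={score:.2f}, meets target: {score >= TARGET_ACCURACY}")
# prints: accuracy=0.67, meets target: False
```

Passing the model call in as a function keeps the test cases and scoring fixed while you revise the prompt, so scores from different drafts stay comparable.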

<CardGroup cols={2}>
  <Card title="Prompt generator notebook" icon="link" href="https://colab.research.google.com/github/anthropics/claude-cookbooks/blob/main/misc/metaprompt.ipynb">
    Don’t have a first draft prompt? Generate one with the metaprompt recipe from the Claude Cookbook.
  </Card>

  <Card title="Prompting best practices" icon="link" href="https://platform.claude.com/docs/en/build-with-claude/prompt-engineering/claude-prompting-best-practices">
    Start here for model-specific tuning guidance on Claude’s latest models.
  </Card>
</CardGroup>

***

## When to prompt engineer

This guide focuses on success criteria that are controllable through prompt engineering. Not every success criterion or failing eval is best solved by prompt engineering. For example, you can sometimes improve latency and cost more easily by choosing a different model.
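
One way to check whether a model change would help more than a prompt change is to hold the prompts fixed and vary only the model. The following is a minimal sketch for latency, assuming exact-match grading. The model names, delays, test cases, and helper functions are hypothetical stand-ins, not measurements of real models.

```python
import time
from dataclasses import dataclass
from typing import Callable, Optional


@dataclass(frozen=True)
class Result:
    name: str
    accuracy: float
    mean_latency_s: float


def measure(
    name: str, call_model: Callable[[str], str], cases: list[tuple[str, str]]
) -> Result:
    """Run every (prompt, expected) pair; record accuracy and mean latency."""
    correct = 0
    start = time.perf_counter()
    for prompt, expected in cases:
        correct += call_model(prompt).strip() == expected
    elapsed = time.perf_counter() - start
    return Result(name, correct / len(cases), elapsed / len(cases))


def fastest_passing(results: list[Result], min_accuracy: float) -> Optional[Result]:
    """Return the lowest-latency result that meets the accuracy bar, or None."""
    passing = [r for r in results if r.accuracy >= min_accuracy]
    return min(passing, key=lambda r: r.mean_latency_s, default=None)


def make_stub(delay_s: float) -> Callable[[str], str]:
    """Hypothetical model: waits delay_s seconds, then uppercases the prompt."""
    def call(prompt: str) -> str:
        time.sleep(delay_s)
        return prompt.upper()
    return call


cases = [("yes", "YES"), ("no", "NO")]  # hypothetical test cases
results = [
    measure("model-a", make_stub(0.05), cases),   # slower stub
    measure("model-b", make_stub(0.005), cases),  # faster stub
]
best = fastest_passing(results, min_accuracy=0.9)
print(best.name if best else "no model meets the accuracy bar")
```

If a faster model already meets your quality bar, switching models may be the simpler fix. If none does, the prompt is worth revisiting. Cost could be compared the same way by recording it alongside latency.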

***

## How to prompt engineer

All prompting techniques (from clarity and examples to XML structuring, role prompting, thinking, and prompt chaining) are covered in [Prompting best practices](https://platform.claude.com/docs/en/build-with-claude/prompt-engineering/claude-prompting-best-practices). That’s the living reference; start there.
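
As a rough illustration of how some of these techniques combine, the sketch below assembles a prompt that uses a role, clear instructions, examples, and XML structuring. The task, the tag names, and the `build_prompt` helper are hypothetical choices for this example, not required conventions.

```python
def build_prompt(
    role: str, instructions: str, examples: list[tuple[str, str]], document: str
) -> dict[str, str]:
    """Hypothetical helper: return a system prompt and an XML-structured user message."""
    # Examples: each input/output pair gets its own tags (tag names are arbitrary)
    example_xml = "\n".join(
        f"<example>\n<input>{source}</input>\n<output>{label}</output>\n</example>"
        for source, label in examples
    )
    # XML structuring: tags separate instructions, examples, and the input document
    user = (
        f"<instructions>\n{instructions}\n</instructions>\n"
        f"<examples>\n{example_xml}\n</examples>\n"
        f"<document>\n{document}\n</document>"
    )
    # Role prompting: the role is kept apart from the task as the system prompt
    return {"system": role, "user": user}


prompt = build_prompt(
    role="You are a support engineer who triages incoming tickets.",
    instructions="Label the ticket as bug, question, or feature. Reply with the label only.",
    examples=[
        ("The app crashes on login.", "bug"),
        ("Can you add a dark mode?", "feature"),
    ],
    document="How do I reset my password?",
)
print(prompt["system"])
print(prompt["user"])
```

Keeping each part in its own tagged section makes it easier to change one element at a time and rerun your evals.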

For general prompt engineering craft beyond Claude-specific techniques, see the blog post on [best practices for prompt engineering](https://claude.com/blog/best-practices-for-prompt-engineering).

***

## Prompt engineering tutorial

If you learn best by doing, start with one of the interactive tutorials instead.

<CardGroup cols={2}>
  <Card title="GitHub prompting tutorial" icon="link" href="https://github.com/anthropics/prompt-eng-interactive-tutorial">
    An example-filled tutorial on prompt engineering fundamentals. It was written for Claude 3 models, so follow Prompting best practices where the two differ.
  </Card>

  <Card title="Google Sheets prompting tutorial" icon="link" href="https://docs.google.com/spreadsheets/d/19jzLgRruG9kjUQNKtCg1ZjdD6l6weA6qRXG5zLIAhC8">
    A lighter-weight version of the prompt engineering tutorial, as an interactive spreadsheet.
  </Card>
</CardGroup>