---
title: Prompting Claude Opus 4.8
url: https://platform.claude.com/docs/en/build-with-claude/prompt-engineering/prompting-claude-opus-4-8
description: Behavioral differences and prompting patterns for Claude Opus 4.8, covering verbosity, effort calibration, tool use, subagents, and frontend defaults.
---

This guide covers the prompting patterns specific to Claude Opus 4.8. For the model’s specifications, see [Claude Opus 4.8](https://platform.claude.com/docs/en/models/opus-4-8/overview). To move to the latest Opus model, see the [Claude Opus 5.6 migration guide](https://platform.claude.com/docs/en/models/opus-5-6/migration-guide#migrating-from-claude-opus-4-8). For techniques that apply across all current Claude models, see [Prompting best practices](https://platform.claude.com/docs/en/build-with-claude/prompt-engineering/claude-prompting-best-practices).

Claude Opus 4.8 has particular strengths in long-horizon agentic work, knowledge work, vision, and memory tasks. It performs well on existing Claude Opus 4.7 prompts without changes. The following patterns cover the behaviors that most often require tuning.

## Response length and verbosity

Claude Opus 4.8 calibrates response length to its estimate of the task’s complexity, rather than defaulting to a fixed verbosity. This usually means shorter answers on simple lookups and much longer ones on open-ended analysis.

If your product depends on a specific output style or length, you might need to tune your prompts. For example, to reduce verbosity, add:

```text wrap
Provide concise, focused responses. Skip non-essential context, and keep examples minimal.
```

If you see a specific kind of verbosity (such as over-explaining), add instructions to your prompt that target it. Positive examples that show the level of concision you want tend to be more effective than negative examples or instructions that tell the model what not to do.

## Calibrating effort and thinking depth

The [effort parameter](https://platform.claude.com/docs/en/build-with-claude/effort) lets you balance Claude’s intelligence against token spend: lower effort trades capability for faster responses and lower cost. Start with `xhigh` effort for coding and agentic use cases, and use at least `high` effort for most intelligence-sensitive use cases. Experiment with the other levels to further tune token usage and intelligence:

* **`max`:** Max effort can improve performance in some use cases, but the extra tokens might bring diminishing returns, and this setting is sometimes prone to overthinking. Test it on your most intelligence-demanding tasks.
* **`xhigh`:** Extra high effort is the best setting for most coding and agentic use cases.
* **`high`:** This setting balances token usage and intelligence. For most intelligence-sensitive use cases, use a minimum of `high` effort.
* **`medium`:** Good for cost-sensitive use cases that can give up some intelligence to reduce token usage.
* **`low`:** Reserve for short, scoped tasks and latency-sensitive workloads that are not intelligence-sensitive.
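
One way to encode these recommendations is a small lookup of starting points. This is a minimal sketch: the effort values come from the list, while the workload labels, the `starting_effort` helper, and the fallback to `high` are hypothetical choices for illustration.

```python
# Assumption: the keys are hypothetical workload labels, not API values.
STARTING_EFFORT = {
    "coding": "xhigh",
    "agentic": "xhigh",
    "intelligence_sensitive": "high",
    "cost_sensitive": "medium",
    "latency_sensitive": "low",
}


def starting_effort(workload: str) -> str:
    """Hypothetical helper: return a starting effort level for a workload."""
    # Assumption: unrecognized workloads fall back to "high".
    return STARTING_EFFORT.get(workload, "high")


print(starting_effort("coding"))  # xhigh
```

The table leaves out `max` because it is a level to test on demanding tasks rather than a default.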

Claude Opus 4.8 respects effort levels strictly, especially at the low end. At `low` and `medium`, the model scopes its work to what was asked rather than going beyond the request. This helps latency and cost, but at `low` effort the model might under-think moderately complex tasks.

If you observe shallow reasoning on complex problems, raise effort to `high` or `xhigh` rather than prompting around it. If you need to keep effort at `low` for latency, add targeted guidance:

```text wrap
This task involves multistep reasoning. Think carefully through the problem before responding.
```

Effort is likely to be more important for this model than for any prior Opus, so experiment with it actively when you upgrade.
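
A simple experiment is to sweep the levels from lowest to highest and keep the first one that meets your quality bar. In this sketch, `lowest_passing_effort` and the `run_eval` callback are hypothetical, and the scores are made-up placeholders rather than measured results.

```python
from typing import Callable, Optional

# Ordered from lowest to highest effort.
EFFORT_LEVELS = ["low", "medium", "high", "xhigh", "max"]


def lowest_passing_effort(
    run_eval: Callable[[str], float], min_score: float
) -> Optional[str]:
    """Hypothetical helper: return the lowest effort whose score meets min_score."""
    for effort in EFFORT_LEVELS:
        # Assumption: run_eval runs your eval set at this effort and returns a score.
        if run_eval(effort) >= min_score:
            return effort
    return None  # No level met the bar.


# Placeholder scores for illustration only.
scores = {"low": 0.60, "medium": 0.75, "high": 0.85, "xhigh": 0.90, "max": 0.90}
print(lowest_passing_effort(lambda effort: scores[effort], min_score=0.80))  # high
```

Stopping at the first passing level avoids paying for eval runs at the more expensive settings.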

On Claude Opus 4.8, thinking is off unless you explicitly set `thinking: {type: "adaptive"}`. The triggering behavior for [adaptive thinking](https://platform.claude.com/docs/en/build-with-claude/thinking) is steerable. If you find the model thinking more often than you’d like, which can occur with large or complex system prompts, add guidance to steer it. As always, measure the effect of any prompting changes on performance. Example:

```text wrap
Thinking adds latency and should only be used when it will meaningfully improve answer quality — typically for problems that require multistep reasoning. When in doubt, respond directly.
```

Conversely, if you’re running hard workloads at `medium` and seeing under-thinking, raise effort first. If you need finer control, prompt for more thinking directly.

<Note>
  If you are running Claude Opus 4.8 at `max` or `xhigh` effort, set a large max output token budget so the model has room to think and act across its subagents and tool calls. Start at 64k tokens and tune from there.
</Note>
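
The following sketch combines effort, adaptive thinking, and the output budget in one request body. The `thinking` value and the 64k starting budget come from this guide. The model ID `claude-opus-4-8`, the placement of effort under `output_config`, the 16k budget for lower levels, and the `build_request` helper are assumptions, so check them against the API reference.

```python
def build_request(prompt: str, effort: str = "xhigh", think: bool = True) -> dict:
    """Hypothetical helper: assemble a Messages API request body (does not send it)."""
    request = {
        "model": "claude-opus-4-8",  # Assumption: verify the exact model ID.
        # 64k for xhigh and max; 16k otherwise is an arbitrary assumption.
        "max_tokens": 64_000 if effort in ("xhigh", "max") else 16_000,
        "output_config": {"effort": effort},  # Assumption: field location.
        "messages": [{"role": "user", "content": prompt}],
    }
    if think:
        # Thinking is off unless this field is set explicitly.
        request["thinking"] = {"type": "adaptive"}
    return request


request = build_request("Refactor the payment module and run the tests.")
print(request["max_tokens"])  # 64000
```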

## Tool use triggering

Claude Opus 4.8 tends to favor reasoning over tool calls, which produces better results in most cases. If you want more tool use, raise effort, especially for knowledge work: `high` and `xhigh` show substantially more tool use in agentic search and coding. You can also tell the model explicitly when and how to use its tools. For instance, if the model is not using your web search tools, clearly describe why and how it should use them.
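
One possible place for that guidance is the tool description itself. This sketch defines a hypothetical custom tool named `search_web`, assuming the `name`, `description`, and `input_schema` layout for tool definitions; the wording is an example to adapt, not tested prompt language.

```python
# Assumption: "search_web" is a hypothetical custom tool, not a built-in one.
search_tool = {
    "name": "search_web",
    "description": (
        # What the tool does.
        "Search the web and return matching page excerpts. "
        # When to call it.
        "Use this tool whenever the answer depends on recent events, prices, "
        "or version numbers. "
        # Why calling it beats reasoning from memory.
        "These facts change often, so recalled values might be out of date. "
        # How to call it.
        "Send one short, specific query per call."
    ),
    "input_schema": {
        "type": "object",
        "properties": {
            "query": {"type": "string", "description": "A short search query."}
        },
        "required": ["query"],
    },
}
```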

## User-facing progress updates

Claude Opus 4.8 gives the user more regular, higher-quality updates throughout long agentic traces. If you’ve added scaffolding to force interim status messages (“After every 3 tool calls, summarize progress”), try removing it. If the length or content of the updates doesn’t fit your use case, describe in the prompt what they should look like and provide examples.
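
As a rough sketch, a system prompt could pair a description of the updates with sample messages instead of a fixed schedule. The `with_update_style` helper, the tag names, and the wording are all hypothetical.

```python
def with_update_style(system_prompt: str, style: str, examples: list) -> str:
    """Hypothetical helper: append a progress-update description and examples."""
    # Assumption: the tag names are arbitrary delimiters chosen for this sketch.
    shown = "\n".join(f"<example>{example}</example>" for example in examples)
    return (
        f"{system_prompt}\n\n"
        f"<progress_updates>\n{style}\n{shown}\n</progress_updates>"
    )


system = with_update_style(
    "You are a coding agent.",
    "Keep each update to one sentence: what you finished and what comes next.",
    ["Fixed the failing import; running the test suite next."],
)
print(system)
```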

## More literal instruction following

Claude Opus 4.8 interprets prompts literally, particularly at lower effort levels. It does not silently generalize an instruction from one item to another, and it does not infer requests you didn’t make. The upside of this literalism is more precision and less wasted work, so the model generally performs better in API use cases with carefully tuned prompts, structured extraction, and pipelines where you want predictable behavior. If you need Claude to apply an instruction broadly, state the scope explicitly (for example, “Apply this formatting to every section, not just the first one”).

## Tone and writing style

As with any new model, prose style on long-form writing might shift. Claude Opus 4.8 tends toward a direct, opinionated style with minimal validation-forward phrasing and sparing emoji use. If your product relies on a specific voice, re-evaluate style prompts against the new baseline.

For instance, if your product voice is warmer or more conversational, add:

```text wrap
Use a warm, collaborative tone. Acknowledge the user's framing before answering.
```

## Controlling subagent spawning

Claude Opus 4.8 tends to spawn fewer subagents by default. This behavior is steerable through prompting, so give the model explicit guidance about when subagents are desirable. A toy example for a coding use case:

```text wrap
Do not spawn a subagent for work you can complete directly in a single response (e.g. refactoring a function you can already see).

Spawn multiple subagents in the same turn when fanning out across items or reading multiple files.
```

## Design and frontend defaults

Claude Opus 4.8 has strong design instincts, with a consistent default house style: warm cream/off-white backgrounds (\~`#F4F1EA`), serif display type (Georgia, Fraunces, Playfair), italic word-accents, and a terracotta/amber accent. This reads well for editorial, hospitality, and portfolio briefs, but is a poor fit for dashboards, dev tools, fintech, healthcare, or enterprise apps. The default appears in slide decks and web UIs.

This default is persistent. Generic instructions (“don’t use cream,” “make it clean and minimal”) tend to shift the model to a different fixed palette rather than producing variety. Two approaches work reliably:

**1. Specify a concrete alternative.** The model follows explicit specs precisely:

```text wrap
Design a desktop landing page for a supplement brand called AEFRM.

The visual direction should come from a cold monochrome atmosphere using pale silver-gray tones that gradually deepen into blue-gray and near-black, similar to a misted metallic surface.

The page should feel sharp and controlled, with a strong sense of structure and restraint.

Use this tonal system across the full page instead of introducing bright accent colors.

Use the uploaded image on the hero design in black and white.

The layout should be built with clear horizontal sections and a centered max-width container. Use 4px corner radius consistently across cards, buttons, inputs, and media frames. Margins should feel generous, with enough empty space around each section so the page breathes.

Typography should use a square, angular sans-serif with wider letter spacing than usual, especially in headings and navigation, so the text feels more engineered and less compressed. Headline text can be large and uppercase, while supporting copy remains short and sparse. The sub texts should be written with Alumni Sans SC in 4-6px like tiny little texts on corners bottom centre like that.

For the structure, start with a hero section containing a strong product statement, one short supporting paragraph, and a clean product placeholder or packshot frame. Below that, add a benefit grid with three or four blocks, then a formulation or ingredients section, and finally a CTA.

Buttons should be flat and precise, with subtle hover changes using transition: all 160ms ease-out, where brightness and border contrast shift slightly rather than using dramatic motion.

Color palette should stay within this range:
#E9ECEC, #C9D2D4, #8C9A9E, #44545B, #11171B.
```

**2. Have the model propose options before building.** This breaks the default and gives users control. If you previously relied on `temperature` for design variety, use this approach; it produces meaningfully different directions across runs. Example prompt:

```text wrap
Before building, propose 4 distinct visual directions tailored to this brief (each as: bg hex / accent hex / typeface — one-line rationale). Ask the user to pick one, then implement only that direction.
```
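
If your product shows the proposals as selectable options, you could parse them and send the user’s choice back as the next turn. This sketch assumes the model puts each direction on its own line in the requested format with six-digit hex colors; the helper names and the sample reply are hypothetical.

```python
import re

# Assumption: one direction per line, as "bg / accent / typeface <dash> rationale".
# The separator can be an em dash (\u2014) or a hyphen.
DIRECTION = re.compile(
    r"(?P<bg>#[0-9A-Fa-f]{6})\s*/\s*(?P<accent>#[0-9A-Fa-f]{6})\s*/\s*"
    r"(?P<typeface>.+?)\s+[\u2014-]\s+(?P<rationale>.+)"
)


def parse_directions(reply: str) -> list:
    """Hypothetical helper: extract each proposed direction, skipping other lines."""
    matches = (DIRECTION.search(line) for line in reply.splitlines())
    return [match.groupdict() for match in matches if match]


def follow_up(direction: dict) -> str:
    """Hypothetical helper: turn the chosen direction into the next user message."""
    return (
        f"Implement only this direction: background {direction['bg']}, "
        f"accent {direction['accent']}, typeface {direction['typeface']}."
    )


# Made-up reply, shortened to two directions.
reply = (
    "Here are some options:\n"
    "1. #11171B / #8C9A9E / Alumni Sans SC - cold and engineered\n"
    "2. #E9ECEC / #44545B / Georgia - quiet and editorial"
)
options = parse_directions(reply)
print(follow_up(options[0]))
```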

Claude Opus 4.8 also needs less frontend design prompting than previous models to avoid the generic patterns that users call the “AI slop” aesthetic. For earlier models, Anthropic recommended a longer prompt snippet in the [frontend-design skill](https://github.com/anthropics/claude-code/blob/main/plugins/frontend-design/skills/frontend-design/SKILL.md). Claude Opus 4.8 generates distinctive, creative frontends with less guidance. The following shorter snippet works well alongside the preceding advice on variety:

```text wrap
<frontend_aesthetics>
NEVER use generic AI-generated aesthetics like overused font families (Inter, Roboto, Arial, system fonts), cliched color schemes (particularly purple gradients on white or dark backgrounds), predictable layouts and component patterns, and cookie-cutter design that lacks context-specific character. Use unique fonts, cohesive colors and themes, and animations for effects and micro-interactions.
</frontend_aesthetics>
```

## Interactive coding products

Claude Opus 4.8’s token usage and behavior can differ between autonomous, asynchronous coding agents with a single user turn and interactive, synchronous coding agents with multiple user turns. It tends to use more tokens in interactive settings, primarily because it reasons more after user turns. That extra reasoning can improve long-horizon coherence, instruction following, and coding quality in long, interactive sessions. To maximize both performance and token efficiency in coding products, use `xhigh` or `high` effort, add autonomous features such as an auto mode, and reduce the number of interactions required from your users.

When you limit user interactions, specify the task, intent, and relevant constraints in the first human turn. A clear, accurate, well-specified task description helps maximize autonomy and intelligence while minimizing the extra tokens spent after user turns. Because Claude Opus 4.8 is more autonomous than prior models, this usage pattern helps maximize performance. In contrast, ambiguous or underspecified prompts spread across multiple user turns tend to reduce token efficiency and sometimes performance.
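
A product can encourage this pattern by collecting the task, intent, and constraints before the first request. The sketch below is one way to do that; the `first_turn` helper, its tag names, and the sample task are hypothetical.

```python
def first_turn(task: str, intent: str, constraints: list) -> dict:
    """Hypothetical helper: pack the full specification into one user message."""
    # Reject empty fields so gaps are filled now instead of in later turns.
    if not (task.strip() and intent.strip() and constraints):
        raise ValueError("task, intent, and constraints are all required")
    bullets = "\n".join(f"- {constraint}" for constraint in constraints)
    # Assumption: the tag names are arbitrary delimiters chosen for this sketch.
    content = (
        f"<task>{task}</task>\n"
        f"<intent>{intent}</intent>\n"
        f"<constraints>\n{bullets}\n</constraints>"
    )
    return {"role": "user", "content": content}


message = first_turn(
    task="Add retry logic to the HTTP client.",
    intent="Reduce failures caused by transient network errors.",
    constraints=["Do not add dependencies.", "Keep the public API unchanged."],
)
print(message["content"])
```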

## Code review harnesses

Claude Opus 4.8 is meaningfully better at finding bugs than prior models, with both higher recall and higher precision in internal evals. However, if your code review harness was tuned for an earlier model, you might initially see lower recall. This is likely a harness effect, not a capability regression.

When a review prompt says things such as “only report high-severity issues,” “be conservative,” or “don’t nitpick,” Claude Opus 4.8 might follow that instruction more faithfully than earlier models did: it might investigate the code just as thoroughly, identify the bugs, and then omit findings it judges to be below your stated bar, especially lower-severity bugs. Precision typically rises, but measured recall can fall even though the model’s underlying bug-finding ability has improved.
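
A toy calculation shows how this can happen. It scores one set of investigated findings under two reporting bars. The findings, the count of known bugs, and the `precision_recall` helper are made up for illustration and are not eval results.

```python
# Hypothetical findings from a single investigation: (severity, is_real_bug).
findings = [
    ("high", True), ("high", True),
    ("low", True), ("low", True),
    ("low", False), ("low", False),
]
KNOWN_BUGS = 5  # Assumption: one real bug was never found.


def precision_recall(reported: list) -> tuple:
    """Hypothetical helper: score a non-empty list of reported findings."""
    true_positives = sum(1 for _, is_real in reported if is_real)
    return true_positives / len(reported), true_positives / KNOWN_BUGS


report_all = precision_recall(findings)
high_only = precision_recall([f for f in findings if f[0] == "high"])

print("all:  precision %.2f, recall %.2f" % report_all)  # 0.67, 0.80
print("high: precision %.2f, recall %.2f" % high_only)  # 1.00, 0.40
```

The investigation is identical in both cases; only the reporting bar changes.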

To recover recall, try the following recommended prompt language:

```text wrap
Report every issue you find, including ones you are uncertain about or consider low-severity. Do not filter for importance or confidence at this stage - a separate verification step will do that. Your goal here is coverage: it is better to surface a finding that later gets filtered out than to silently drop a real bug. For each finding, include your confidence level and an estimated severity so a downstream filter can rank them.
```

You can use this prompt even without an actual second step, but moving confidence filtering out of the finding step often helps. If your harness has a separate verification, deduplication, or ranking stage, tell the model explicitly that its job at the finding stage is coverage rather than filtering.
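
A downstream stage might look like the following minimal sketch, which deduplicates, filters by confidence, and ranks. It assumes you have already parsed the model’s findings into records with a numeric confidence from 0 to 1; the field names, severity labels, and 0.5 threshold are hypothetical.

```python
from dataclasses import dataclass

SEVERITY_RANK = {"high": 0, "medium": 1, "low": 2}  # Assumption: three labels.


@dataclass(frozen=True)
class Finding:
    """Hypothetical record for one reported issue."""
    file: str
    line: int
    severity: str
    confidence: float


def filter_findings(findings: list, min_confidence: float = 0.5) -> list:
    """Hypothetical helper: deduplicate, drop low-confidence items, then rank."""
    best = {}
    for finding in findings:
        # Assumption: same file and line means a duplicate; keep the most confident.
        key = (finding.file, finding.line)
        if key not in best or finding.confidence > best[key].confidence:
            best[key] = finding
    kept = [f for f in best.values() if f.confidence >= min_confidence]
    # Most severe first; ties go to the higher confidence.
    return sorted(kept, key=lambda f: (SEVERITY_RANK[f.severity], -f.confidence))


ranked = filter_findings([
    Finding("a.py", 10, "low", 0.9),
    Finding("b.py", 3, "high", 0.6),
    Finding("b.py", 3, "high", 0.8),  # Duplicate location, higher confidence.
    Finding("c.py", 7, "medium", 0.2),  # Below the threshold.
])
print([(f.file, f.confidence) for f in ranked])  # [('b.py', 0.8), ('a.py', 0.9)]
```

Keeping the threshold in code lets you retune it against stored findings without rerunning the model.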

If you do want the model to self-filter in a single pass, be concrete about what the reporting threshold is rather than using qualitative terms such as “important”: for example, “report any bugs that could cause incorrect behavior, a test failure, or a misleading result; only omit nits like pure style or naming preferences.”

Iterate on prompts against a subset of your evals or test cases to validate recall or F1 score gains.
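
To compare prompt variants, you could pool true positives, false positives, and false negatives across test cases and compute micro-averaged recall and F1. This sketch assumes each reported finding has already been matched to a bug ID; the `score` helper, variant names, and data are hypothetical.

```python
def score(labels: dict, reported: dict) -> dict:
    """Hypothetical helper: micro-averaged recall and F1 across test cases."""
    tp = fp = fn = 0
    for case, bugs in labels.items():
        found = reported.get(case, set())
        tp += len(found & bugs)  # Real bugs that were reported.
        fp += len(found - bugs)  # Reports that match no known bug.
        fn += len(bugs - found)  # Real bugs that were missed.
    recall = tp / (tp + fn) if tp + fn else 0.0
    denominator = 2 * tp + fp + fn
    f1 = 2 * tp / denominator if denominator else 0.0  # F1 = 2TP / (2TP + FP + FN)
    return {"recall": recall, "f1": f1}


# Made-up data for illustration.
labels = {"case1": {"a", "b"}, "case2": {"c"}}
variants = {
    "conservative": {"case1": {"a"}},
    "coverage": {"case1": {"a", "b", "x"}, "case2": {"c"}},
}
results = {name: score(labels, output) for name, output in variants.items()}
print(max(results, key=lambda name: results[name]["f1"]))  # coverage
```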

## Computer use

Claude Opus 4.8 supports computer use through the `computer_toolset_20260801` toolset and the `computer_20251124` tool version. It also supports the [browser use tool](https://platform.claude.com/docs/en/agents-and-tools/tool-use/browser-use-tool) (`browser_toolset_20260801`) for tasks inside webpages. [Computer use](https://platform.claude.com/docs/en/agents-and-tools/tool-use/computer-use-tool) works across resolutions, up to a maximum of 2576px / 3.75MP. Internal testing shows that sending images at 1080p provides a good balance of performance and cost.

For particularly cost-sensitive workloads, 720p and 1366×768 are lower-cost options with strong performance. Run your own tests to find the best settings for your use case; experimenting with effort can also help tune the model’s behavior.
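
The sizing arithmetic for downscaling a screenshot can be sketched as follows. It assumes that the 2576px limit applies to the longer edge and that the model returns coordinates relative to the image you sent, so confirm both in the computer use documentation. The helper names are hypothetical.

```python
MAX_EDGE = 2576  # Assumption: the limit applies to the longer edge.
MAX_PIXELS = 3_750_000  # 3.75MP


def fit_to_target(width: int, height: int, target: tuple = (1920, 1080)) -> tuple:
    """Hypothetical helper: shrink to fit target, keeping aspect ratio; never upscale."""
    scale = min(1.0, target[0] / width, target[1] / height)
    return round(width * scale), round(height * scale)


def within_limits(width: int, height: int) -> bool:
    """Hypothetical helper: check a size against both limits."""
    return max(width, height) <= MAX_EDGE and width * height <= MAX_PIXELS


def to_screen(point: tuple, sent: tuple, screen: tuple) -> tuple:
    """Hypothetical helper: map a point on the sent image back to the real screen."""
    # Assumption: the model's coordinates are relative to the image it received.
    return round(point[0] * screen[0] / sent[0]), round(point[1] * screen[1] / sent[1])


screen = (3840, 2160)
sent = fit_to_target(*screen)
print(sent)  # (1920, 1080)
print(to_screen((960, 540), sent, screen))  # (1920, 1080)
```

Pass `target=(1280, 720)` or `target=(1366, 768)` to try the lower-cost options.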