---
title: Prompting Claude Sonnet 5
url: https://platform.claude.com/docs/en/build-with-claude/prompt-engineering/prompting-claude-sonnet-5
description: Behavioral differences and prompting patterns for Claude Sonnet 5, covering effort, adaptive thinking defaults, and tool use.
---

This guide covers the prompting patterns specific to Claude Sonnet 5. For the model’s specifications, see [Claude Sonnet 5](https://platform.claude.com/docs/en/models/sonnet-5/overview). For techniques that apply across all current Claude models, see [Prompting best practices](https://platform.claude.com/docs/en/build-with-claude/prompt-engineering/claude-prompting-best-practices).

Claude Sonnet 5 has particular strengths in coding and agentic tasks. It performs well out of the box on existing Claude Sonnet 4.6 prompts. The patterns in this guide cover the behaviors that most often require tuning.

## Response length and verbosity

Claude Sonnet 5 calibrates response length to the complexity of the task rather than defaulting to a fixed verbosity. This usually means shorter answers on simple lookups and longer ones on open-ended analysis.

If your product depends on a certain style or length of output, you might need to tune your prompts. For example, to decrease verbosity, add:

```text wrap
Provide concise, focused responses. Skip non-essential context, and keep examples minimal.
```

If you see specific kinds of verbosity (such as over-explaining), add instructions to your prompt that target them. Positive examples that show the level of concision you want tend to be more effective than negative examples or instructions that tell the model what not to do.
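
As a minimal sketch of the positive-example approach, the following helper appends short sample answers to the concision instruction. The sample pairs, the XML tag names, and `concise_system_prompt` are illustrative assumptions; substitute examples drawn from your own product.

```python
INSTRUCTION = (
    "Provide concise, focused responses. "
    "Skip non-essential context, and keep examples minimal."
)

# Hypothetical positive examples: each pair shows the concision to imitate.
EXAMPLES = [
    ("What port does HTTPS use by default?", "443."),
    ("How do I list hidden files in a Unix shell?", "Run ls -a."),
]


def concise_system_prompt(examples: list[tuple[str, str]]) -> str:
    """Hypothetical helper: combine the instruction with tagged examples."""
    blocks = [
        f"<example>\n<question>{question}</question>\n<answer>{answer}</answer>\n</example>"
        for question, answer in examples
    ]
    return "\n\n".join([INSTRUCTION, "Match the length of these answers:", *blocks])


print(concise_system_prompt(EXAMPLES))
```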

## Calibrating effort and thinking depth

The [effort parameter](https://platform.claude.com/docs/en/build-with-claude/effort) lets you balance Claude’s intelligence against token spend: lower settings trade capability for faster responses and lower costs. On Claude Sonnet 5, effort defaults to `high`, the same as on Claude Sonnet 4.6. For the hardest coding and agentic tasks, raise effort to `xhigh`. Experiment with the other effort levels to further tune token usage and intelligence:

* **`max`:** Absolute maximum capability with no constraints on token spending.
* **`xhigh`:** Extra-high effort. The recommended setting for the hardest coding and agentic use cases.
* **`high`:** The default. This setting balances token usage and intelligence for most use cases.
* **`medium`:** Good for cost-sensitive use cases that need to reduce token usage and can accept some loss of intelligence.
* **`low`:** Reserve for short, scoped tasks and latency-sensitive workloads that are not intelligence-sensitive.
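
The levels above can be sketched as a request body that selects effort per task. The model ID `claude-sonnet-5`, the placement of effort under `output_config`, the `max_tokens` value, and the `build_request` helper are assumptions for illustration; check the effort documentation for the exact field names.

```python
import json

EFFORT_LEVELS = ("low", "medium", "high", "xhigh", "max")


def build_request(prompt: str, effort: str = "high", max_tokens: int = 16000) -> dict:
    """Hypothetical helper: build a request body with an explicit effort level."""
    if effort not in EFFORT_LEVELS:
        raise ValueError(f"unknown effort level: {effort!r}")
    return {
        "model": "claude-sonnet-5",  # Assumed model ID.
        "max_tokens": max_tokens,  # Assumed value; size it for your workload.
        "output_config": {"effort": effort},  # Assumed location of the effort field.
        "messages": [{"role": "user", "content": prompt}],
    }


# A hard coding task uses xhigh; a short, scoped lookup uses low.
hard_task = build_request("Find and fix the race condition in this module.", effort="xhigh")
quick_task = build_request("Which HTTP status code means 'not found'?", effort="low")
print(json.dumps(hard_task, indent=2))
```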

As a rough cross-model mapping when migrating: Claude Sonnet 5 at `medium` is comparable in intelligence to Claude Sonnet 4.6 at `high`, and Claude Sonnet 5 at `high` is comparable to Claude Sonnet 4.6 at `max`. When benchmarking, match by observed thinking length rather than effort name.
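
One way to match by observed thinking length is to compare medians over the same prompt set, as in this sketch. The lengths are made-up placeholders rather than measurements, and both `closest_effort` and the choice of the median are assumptions.

```python
from statistics import median

# Rough mapping from this guide: Sonnet 4.6 effort -> Sonnet 5 starting point.
STARTING_EFFORT = {"high": "medium", "max": "high"}


def closest_effort(baseline: list[int], candidates: dict[str, list[int]]) -> str:
    """Hypothetical helper: pick the level whose median length is nearest the baseline's."""
    target = median(baseline)
    return min(candidates, key=lambda level: abs(median(candidates[level]) - target))


# Placeholder thinking lengths (not real measurements), one entry per prompt.
baseline_lengths = [900, 1000, 1100]
candidate_lengths = {
    "low": [300, 350, 400],
    "medium": [950, 1050, 1200],
    "high": [1800, 2000, 2300],
}
print(closest_effort(baseline_lengths, candidate_lengths))  # medium
```

Record both sets of lengths in the same unit. The two models use different tokenizers, so raw token counts are not directly comparable.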

Claude Sonnet 5 respects effort levels strictly, especially at the low end. At `low` and `medium`, the model scopes its work to what was asked rather than going beyond the request. This is good for latency and cost, but on moderately complex tasks running at `low` effort there is some risk of under-thinking.

If you observe shallow reasoning on complex problems, raise effort to `high` or `xhigh` rather than prompting around it. If you need to keep effort at `low` for latency, add targeted guidance:

```text wrap
This task involves multistep reasoning. Think carefully through the problem before responding.
```

On Claude Sonnet 5, [adaptive thinking](https://platform.claude.com/docs/en/build-with-claude/thinking) is on by default: requests without a `thinking` field run with adaptive thinking. This is a change from Claude Sonnet 4.6, where the same requests ran without thinking. To turn thinking off entirely, pass `thinking: {type: "disabled"}`. Because `max_tokens` is a hard limit on total output (thinking plus response text), revisit it for workloads that ran without thinking on Claude Sonnet 4.6. For those workloads, also try leaving thinking on and using a lower effort level on Claude Sonnet 5.
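
A minimal sketch of the two migration paths for a request that had no `thinking` field: disable thinking explicitly, or keep the adaptive default with lower effort and extra room in `max_tokens`. The model IDs, the `output_config` location for effort, the headroom value, and both helper names are assumptions.

```python
NEW_MODEL = "claude-sonnet-5"  # Assumed model ID.


def keep_thinking_off(request: dict) -> dict:
    """Hypothetical helper: preserve the old no-thinking behavior explicitly."""
    return {**request, "model": NEW_MODEL, "thinking": {"type": "disabled"}}


def try_thinking_at_low_effort(request: dict, headroom: int = 4000) -> dict:
    """Hypothetical helper: rely on the adaptive default, with room for thinking."""
    return {
        **request,
        "model": NEW_MODEL,
        # Thinking and response text share max_tokens; the headroom value is a guess.
        "max_tokens": request["max_tokens"] + headroom,
        "output_config": {"effort": "low"},  # Assumed location of the effort field.
    }


old_request = {
    "model": "claude-sonnet-4-6",  # Assumed model ID.
    "max_tokens": 1024,
    "messages": [{"role": "user", "content": "Summarize this ticket."}],
}
thinking_off = keep_thinking_off(old_request)
thinking_on = try_thinking_at_low_effort(old_request)
```

Running both variants against the same evaluation set shows whether the added thinking is worth its latency for your workload.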

The triggering behavior for adaptive thinking is steerable. If you find the model emitting thinking blocks more often than you’d like, which can occur with large or complex system prompts, add guidance to steer it. As always, measure the effect of any prompting changes on performance. Example:

```text wrap
Thinking adds latency and should only be used when it will meaningfully improve answer quality, typically for problems that require multistep reasoning. When in doubt, respond directly.
```

Conversely, if you’re running hard workloads at `medium` and seeing under-thinking, raise effort first. If you need finer control, prompt directly for more thorough reasoning.

Manual extended thinking (`thinking: {type: "enabled", budget_tokens: N}`) is not supported on Claude Sonnet 5 and returns a 400 error. It was deprecated on Claude Sonnet 4.6 and is now removed. Use adaptive thinking with the effort parameter instead.
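
To avoid the 400 error when migrating, you could rewrite older requests before sending them. This sketch drops the manual `thinking` block so the adaptive default applies, then sets an effort level. It assumes effort lives under `output_config`, and `replace_manual_thinking` is a hypothetical helper. It takes the effort level as an argument rather than deriving it from `budget_tokens`, because this guide defines no mapping between the two.

```python
def replace_manual_thinking(request: dict, effort: str = "high") -> dict:
    """Hypothetical helper: swap manual extended thinking for adaptive thinking."""
    if request.get("thinking", {}).get("type") != "enabled":
        return dict(request)  # Nothing to migrate; return a shallow copy.
    # Omitting the thinking field enables adaptive thinking on Claude Sonnet 5.
    migrated = {key: value for key, value in request.items() if key != "thinking"}
    # Assumed location of the effort field; other output_config keys are kept.
    migrated["output_config"] = {**request.get("output_config", {}), "effort": effort}
    return migrated


legacy = {
    "max_tokens": 16000,
    "thinking": {"type": "enabled", "budget_tokens": 8000},
    "messages": [{"role": "user", "content": "Plan the database migration."}],
}
migrated = replace_manual_thinking(legacy, effort="xhigh")
```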

<Note>
  If you are running Claude Sonnet 5 at `high`, `xhigh`, or `max` effort, leave headroom in `max_tokens` so the model has room for thinking and tool calls. On long tasks, adaptive thinking can use a large share of the budget; if the budget is tight, you might see a response that is almost entirely thinking followed by a truncated answer and `stop_reason: "max_tokens"`. Raising `max_tokens` or dropping to `medium` effort resolves this. Because Claude Sonnet 5 uses a new tokenizer that produces approximately 30 percent more tokens for the same text, `max_tokens` limits tuned for Claude Sonnet 4.6 might truncate equivalent output. The exact increase depends on the content and workload shape.
</Note>
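
The note above can be sketched as two small helpers: one rescales an old limit by the approximate 30 percent tokenizer increase, and one decides how to retry after `stop_reason: "max_tokens"`. The doubling policy, the `ceiling` value, the `output_config` location for effort, and both function names are assumptions.

```python
import copy
import math


def rescale_max_tokens(old_limit: int, increase_pct: int = 30) -> int:
    """Hypothetical helper: grow a Sonnet 4.6 limit by the approximate increase."""
    return math.ceil(old_limit * (100 + increase_pct) / 100)


def next_attempt(request: dict, stop_reason: str, ceiling: int = 64000):
    """Hypothetical helper: return a retry request, or None if no retry applies."""
    if stop_reason != "max_tokens":
        return None  # The response was not truncated.
    retry = copy.deepcopy(request)
    if retry["max_tokens"] < ceiling:
        # First lever: double the limit, capped at an assumed ceiling.
        retry["max_tokens"] = min(retry["max_tokens"] * 2, ceiling)
        return retry
    # Second lever: drop to medium effort (assumed field location; default is high).
    config = retry.setdefault("output_config", {})
    if config.get("effort", "high") in ("high", "xhigh", "max"):
        config["effort"] = "medium"
        return retry
    return None  # Both levers are exhausted.


print(rescale_max_tokens(4096))  # 5325
```

The rescaled value covers only the tokenizer change, so add further headroom for thinking and tool calls.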

## Tool use triggering

Claude Sonnet 5 is more agentic than Claude Sonnet 4.6 by default: it reaches for tools and runs self-verification loops more readily. With thinking disabled, the model is less likely to call tools or consider searching; if you rely on tool calls with thinking off, add an explicit nudge in the system prompt. Effort is also a lever: `high` and `xhigh` show substantially more tool usage in agentic search and coding. When you want more tool use, you can also state in your prompt when and how the model should use its tools. For instance, if the model is not using your web search tools, clearly describe why and how it should use them.
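
As a sketch of these levers, the following request describes when and why to call a tool, and adds a system-prompt nudge only when thinking is off. The `search_docs` tool, the prompt wording, and `build_tool_request` are hypothetical.

```python
# Hypothetical tool: the description states when to use it and why.
SEARCH_TOOL = {
    "name": "search_docs",
    "description": (
        "Search the product documentation. Use this before answering questions "
        "about pricing, limits, or configuration, because those details change often."
    ),
    "input_schema": {
        "type": "object",
        "properties": {"query": {"type": "string", "description": "Search terms."}},
        "required": ["query"],
    },
}

BASE_SYSTEM = "You are a support assistant."
NUDGE = "Call search_docs before answering product questions instead of relying on memory."


def build_tool_request(question: str, thinking_enabled: bool) -> dict:
    """Hypothetical helper: add the tool-use nudge only when thinking is disabled."""
    request = {
        "model": "claude-sonnet-5",
        "max_tokens": 4096,
        "system": BASE_SYSTEM,
        "tools": [SEARCH_TOOL],
        "messages": [{"role": "user", "content": question}],
    }
    if not thinking_enabled:
        request["thinking"] = {"type": "disabled"}
        request["system"] = f"{BASE_SYSTEM} {NUDGE}"
    return request
```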

## User-facing progress updates

Claude Sonnet 5 provides regular, higher-quality updates to the user throughout long agentic traces. If you’ve added scaffolding to force interim status messages (“After every 3 tool calls, summarize progress”), try removing it. If the length or content of these updates doesn’t suit your use case, describe in the prompt what they should look like and provide examples.

## More literal instruction following

Claude Sonnet 5 interprets prompts literally, particularly at lower effort levels. It does not silently generalize an instruction from one item to another, and it does not infer requests you didn’t make. The upside of this literalism is precision: the model generally performs better for API use cases with carefully tuned prompts, structured extraction, and pipelines where you want predictable behavior. If you need Claude to apply an instruction broadly, state the scope explicitly (for example, “Apply this formatting to every section, not just the first one”).

## Tone and writing style

As with any new model, prose style on long-form writing might shift. If your product relies on a specific voice, re-evaluate style prompts against the new baseline.

For instance, if your product voice is warmer or more conversational, add:

```text wrap
Use a warm, collaborative tone. Acknowledge the user's framing before answering.
```

If you previously relied on `temperature` for stylistic variety, note that setting `temperature`, `top_p`, or `top_k` returns a 400 error on Claude Sonnet 5. This constraint is new for Sonnet-class models. Remove these parameters when migrating, and use system-prompt instructions to guide tone and variety instead.
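
A minimal sketch of that migration step: remove the three sampling parameters and move the style guidance into the system prompt. It assumes `system` is a plain string, and the `drop_sampling_params` helper and sample wording are hypothetical.

```python
UNSUPPORTED_PARAMS = {"temperature", "top_p", "top_k"}


def drop_sampling_params(request: dict, style: str) -> dict:
    """Hypothetical helper: replace sampling parameters with a style instruction."""
    cleaned = {key: value for key, value in request.items() if key not in UNSUPPORTED_PARAMS}
    # Assumes the system prompt is a plain string; skip it if it is missing.
    parts = [part for part in (cleaned.get("system"), style) if part]
    cleaned["system"] = "\n\n".join(parts)
    return cleaned


old_request = {
    "max_tokens": 2048,
    "temperature": 0.9,
    "system": "You write product descriptions.",
    "messages": [{"role": "user", "content": "Describe a ceramic mug."}],
}
new_request = drop_sampling_params(old_request, "Vary sentence openings and rhythm.")
```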

## Design and frontend defaults

Claude Sonnet 5 might settle into a consistent default visual style on open-ended frontend and design briefs. A default house style can read well for some briefs but be a poor fit for dashboards, dev tools, fintech, healthcare, or enterprise apps.

Generic instructions (“don’t use that color,” “make it clean and minimal”) tend to shift the model to a different fixed palette rather than producing variety. Two approaches work reliably:

**1. Specify a concrete alternative.** The model follows explicit specs precisely:

```text wrap
Design a desktop landing page for a supplement brand called AEFRM.

The visual direction should come from a cold monochrome atmosphere using pale silver-gray tones that gradually deepen into blue-gray and near-black, similar to a misted metallic surface.

The page should feel sharp and controlled, with a strong sense of structure and restraint.

Use this tonal system across the full page instead of introducing bright accent colors.

Use the uploaded image on the hero design in black and white.

The layout should be built with clear horizontal sections and a centered max-width container. Use 4px corner radius consistently across cards, buttons, inputs, and media frames. Margins should feel generous, with enough empty space around each section so the page breathes.

Typography should use a square, angular sans-serif with wider letter spacing than usual, especially in headings and navigation, so the text feels more engineered and less compressed. Headline text can be large and uppercase, while supporting copy remains short and sparse. The sub texts should be written with Alumni Sans SC in 4-6px like tiny little texts on corners bottom centre like that.

For the structure, start with a hero section containing a strong product statement, one short supporting paragraph, and a clean product placeholder or packshot frame. Below that, add a benefit grid with three or four blocks, then a formulation or ingredients section, and finally a cta.

Buttons should be flat and precise, with subtle hover changes using transition: all 160ms ease out where brightness and border contrast shift slightly rather than using dramatic motion.

Color palette should stay within this range:
#E9ECEC, #C9D2D4, #8C9A9E, #44545B, #11171B.
```

**2. Have the model propose options before building.** This breaks the default and gives users control. Because `temperature` is not accepted on Claude Sonnet 5, this approach is the recommended way to produce meaningfully different design directions across runs. Example prompt:

```text wrap
Before building, propose 4 distinct visual directions tailored to this brief (each as: bg hex / accent hex / typeface, plus a one-line rationale). Ask the user to pick one, then implement only that direction.
```
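
In an application, this prompt becomes a two-turn exchange: collect the proposals, then send the user’s pick. The sketch below assumes hypothetical `call_model` and `ask_user` callbacks that exchange plain text; the stand-ins in the usage lines only exercise the control flow and do not call the API.

```python
from typing import Callable

PROPOSE = (
    "Before building, propose 4 distinct visual directions tailored to this brief "
    "(each as: bg hex / accent hex / typeface, plus a one-line rationale). "
    "Ask the user to pick one, then implement only that direction."
)


def propose_then_build(
    brief: str,
    call_model: Callable[[list[dict]], str],  # Hypothetical: messages in, text out.
    ask_user: Callable[[str], str],  # Hypothetical: shows options, returns the pick.
) -> str:
    """Run the proposal turn, then the build turn for the chosen direction."""
    messages = [{"role": "user", "content": f"{brief}\n\n{PROPOSE}"}]
    options = call_model(messages)
    choice = ask_user(options)
    # Keep the proposals in the history so the model can resolve the user's pick.
    messages.append({"role": "assistant", "content": options})
    messages.append({"role": "user", "content": f"Implement direction {choice}."})
    return call_model(messages)


# Stand-ins: the fake model reports the history length and the fake user picks "2".
result = propose_then_build(
    "Design a dashboard for a build system.",
    call_model=lambda messages: f"{len(messages)} message(s)",
    ask_user=lambda options: "2",
)
print(result)  # 3 message(s)
```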

To steer away from generic patterns that users call the “AI slop” aesthetic, you can include a short directive in your system prompt. The [frontend-design skill](https://github.com/anthropics/claude-code/blob/main/plugins/frontend-design/skills/frontend-design/SKILL.md) provides a fuller treatment, but this snippet works well alongside the preceding variety approaches:

```text wrap
<frontend_aesthetics>
NEVER use generic AI-generated aesthetics like overused font families (Inter, Roboto, Arial, system fonts), cliched color schemes (particularly purple gradients on white or dark backgrounds), predictable layouts and component patterns, and cookie-cutter design that lacks context-specific character. Use unique fonts, cohesive colors and themes, and animations for effects and micro-interactions.
</frontend_aesthetics>
```

## Interactive coding products

Token usage and behavior can differ between autonomous, asynchronous coding agents with a single user turn and interactive, synchronous coding agents with multiple user turns. To maximize both performance and token efficiency in coding products, use `xhigh` or `high` effort, add autonomous features such as an auto mode, and reduce the number of human interactions required from your users.

When limiting the number of required user interactions, specify the task, intent, and relevant constraints in the first human turn. A clear, accurate, and well-specified task description helps maximize autonomy and intelligence while minimizing the extra tokens spent after each user turn. In contrast, ambiguous or underspecified prompts conveyed progressively over multiple user turns tend to reduce token efficiency and sometimes performance.
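
One way a product could encourage this is to collect the task, intent, and constraints as structured fields and render them into a single first turn. `TaskBrief`, its section labels, and the sample values are assumptions for illustration.

```python
from dataclasses import dataclass, field


@dataclass
class TaskBrief:
    """Hypothetical container for everything the first user turn should state."""

    task: str
    intent: str
    constraints: list[str] = field(default_factory=list)

    def to_message(self) -> dict:
        # Reject empty briefs so the gaps are filled before the agent starts.
        if not self.task.strip() or not self.intent.strip():
            raise ValueError("task and intent are both required")
        lines = [f"Task: {self.task}", f"Intent: {self.intent}"]
        if self.constraints:
            lines.append("Constraints:")
            lines.extend(f"- {item}" for item in self.constraints)
        return {"role": "user", "content": "\n".join(lines)}


brief = TaskBrief(
    task="Add retry logic to the upload client.",
    intent="Uploads should survive brief network failures.",
    constraints=["Do not change the public API.", "Add unit tests."],
)
print(brief.to_message()["content"])
```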

## Code review harnesses

If your code-review harness was tuned for an earlier model, you might initially see lower recall on Claude Sonnet 5. This is likely a harness effect, not a capability regression. When a review prompt says things such as “only report high-severity issues,” “be conservative,” or “don’t nitpick,” Claude Sonnet 5 might follow that instruction more faithfully than earlier models did: it might investigate the code just as thoroughly, identify the bugs, and then not report findings it determines to be below your stated bar. This can show up as the model doing the same depth of investigation but converting fewer investigations into reported findings, especially on lower-severity bugs. Precision typically rises, but measured recall can fall even though the model’s underlying bug-finding ability has improved.
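
A worked example with made-up counts shows how both metrics can move at once. Assume an eval with 20 known bugs, where one run reports 30 findings (14 real) and a more conservative run reports 12 findings (10 real). These numbers are hypothetical, not measured results.

$$
\text{precision} = \frac{\text{real bugs reported}}{\text{findings reported}}, \qquad
\text{recall} = \frac{\text{real bugs reported}}{\text{known bugs}}
$$

$$
\begin{aligned}
\text{permissive run:} \quad & \text{precision} = \tfrac{14}{30} \approx 0.47, & \text{recall} &= \tfrac{14}{20} = 0.70 \\
\text{conservative run:} \quad & \text{precision} = \tfrac{10}{12} \approx 0.83, & \text{recall} &= \tfrac{10}{20} = 0.50
\end{aligned}
$$

Recall counts only reported bugs, so a bug that the model found and then withheld lowers the score just as much as a bug it missed.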

Some recommended prompt language:

```text wrap
Report every issue you find, including ones you are uncertain about or consider low-severity. Do not filter for importance or confidence at this stage - a separate verification step will do that. Your goal here is coverage: it is better to surface a finding that later gets filtered out than to silently drop a real bug. For each finding, include your confidence level and an estimated severity so a downstream filter can rank them.
```

You can use this prompt even without an actual second step, but moving confidence filtering out of the finding step often helps. If your harness has a separate verification, deduplication, or ranking stage, tell the model explicitly that its job at the finding stage is coverage rather than filtering.
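
A minimal sketch of such a downstream stage, assuming the model’s findings have already been parsed into records. The `Finding` fields, the three-level severity scale, the 0 to 1 confidence scale, the threshold, and deduplication by file and line are all assumptions.

```python
from dataclasses import dataclass

SEVERITY_RANK = {"low": 0, "medium": 1, "high": 2}  # Assumed scale.


@dataclass(frozen=True)
class Finding:
    """Hypothetical record for one reported issue."""

    file: str
    line: int
    severity: str
    confidence: float  # Assumed range: 0.0 to 1.0.


def filter_and_rank(findings: list[Finding], min_confidence: float = 0.5) -> list[Finding]:
    """Deduplicate by location, drop low-confidence items, and rank the rest."""
    best: dict[tuple[str, int], Finding] = {}
    for finding in findings:
        key = (finding.file, finding.line)
        # Keep the most confident report for each location.
        if key not in best or finding.confidence > best[key].confidence:
            best[key] = finding
    kept = [f for f in best.values() if f.confidence >= min_confidence]
    # Highest severity first, then highest confidence.
    return sorted(kept, key=lambda f: (SEVERITY_RANK[f.severity], f.confidence), reverse=True)


raw = [
    Finding("auth.py", 10, "high", 0.6),
    Finding("auth.py", 10, "high", 0.9),
    Finding("util.py", 3, "low", 0.8),
    Finding("db.py", 42, "medium", 0.2),
]
ranked = filter_and_rank(raw)
```

Because the threshold lives in code, you can tune the precision and recall trade-off without changing the prompt or rerunning the model.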

If you do want the model to self-filter in a single pass, be concrete about what the reporting threshold is rather than using qualitative terms such as “important”: for example, “report any bugs that could cause incorrect behavior, a test failure, or a misleading result; only omit nits like pure style or naming preferences.”

Iterate on prompts against a subset of your evals or test cases to validate recall or F1 score gains.
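
To compare prompt variants, you could score each one against a labeled set of known bugs. This sketch assumes that every finding has already been matched to a bug ID; the IDs and the `score` helper are hypothetical.

```python
def score(reported: set[str], known: set[str]) -> dict[str, float]:
    """Hypothetical helper: compute precision, recall, and F1 from bug IDs."""
    true_positives = len(reported & known)
    precision = true_positives / len(reported) if reported else 0.0
    recall = true_positives / len(known) if known else 0.0
    total = precision + recall
    # F1 is the harmonic mean of precision and recall.
    f1 = 2 * precision * recall / total if total else 0.0
    return {"precision": precision, "recall": recall, "f1": f1}


# Placeholder labels: "x1" stands for a finding that matches no known bug.
known_bugs = {"b1", "b2", "b3", "b4"}
conservative = score({"b1", "b2"}, known_bugs)
coverage_first = score({"b1", "b2", "b3", "x1"}, known_bugs)
print(coverage_first)  # {'precision': 0.75, 'recall': 0.75, 'f1': 0.75}
```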

## Computer use

Claude Sonnet 5 supports computer use through the `computer_toolset_20260801` toolset and the `computer_20251124` tool version. It also supports the [browser use tool](https://platform.claude.com/docs/en/agents-and-tools/tool-use/browser-use-tool) (`browser_toolset_20260801`) for tasks inside webpages. [Computer use](https://platform.claude.com/docs/en/agents-and-tools/tool-use/computer-use-tool) works across resolutions, up to a maximum of 2576px / 3.75MP. Internal computer use testing shows that sending images at 1080p provides a good balance of performance and cost.

For particularly cost-sensitive workloads, 720p or 1366×768 are lower-cost options with strong performance. Conduct your own testing to find the ideal settings for your use case; experimenting with effort settings can also help tune the model’s behavior.
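
The sizing arithmetic can be sketched as follows: shrink a screenshot to fit the limits and an optional preset, then map coordinates in the downscaled image back to the real screen. This assumes that 2576px applies to the long edge, that 3.75MP means 3,750,000 pixels, and that the model returns coordinates relative to the image it received. Both helpers are hypothetical.

```python
import math

MAX_LONG_EDGE = 2576  # Assumption: the pixel limit applies to the long edge.
MAX_PIXELS = 3_750_000  # Assumption: 3.75MP taken as decimal megapixels.
PRESETS = {"1080p": (1920, 1080), "1366x768": (1366, 768), "720p": (1280, 720)}


def fit_screenshot(width: int, height: int, preset: str = "") -> tuple[int, int]:
    """Hypothetical helper: return a target size that keeps the aspect ratio."""
    scale = min(
        1.0,  # Never upscale.
        MAX_LONG_EDGE / max(width, height),
        math.sqrt(MAX_PIXELS / (width * height)),  # Area shrinks with scale squared.
    )
    if preset:
        box_width, box_height = PRESETS[preset]
        scale = min(scale, box_width / width, box_height / height)
    # Round down so the result stays within the limits.
    return math.floor(width * scale), math.floor(height * scale)


def to_screen(point: tuple[int, int], sent: tuple[int, int], screen: tuple[int, int]):
    """Hypothetical helper: map a point in the sent image to screen coordinates."""
    return round(point[0] * screen[0] / sent[0]), round(point[1] * screen[1] / sent[1])


screen_size = (3840, 2160)
sent_size = fit_screenshot(*screen_size, preset="1080p")
print(sent_size)  # (1920, 1080)
print(to_screen((960, 540), sent_size, screen_size))  # (1920, 1080)
```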